# Authorization
Source: https://modelcontextprotocol.io/docs/2026-07-28/tools/inspector/authorization

How the MCP Inspector performs OAuth, re-authorizes mid-session, and shares tokens between its clients

Remote MCP servers usually require authorization. The Inspector implements the full [authorization](/specification/2026-07-28/basic/authorization) flow in all three clients, sharing the resulting tokens on disk so a login done once is usable everywhere.

## The flow, end to end

**1. Connect, and get refused**

The Inspector connects to the server URL. The server answers `401`. When the
response carries a `WWW-Authenticate` header, it points at the
protected-resource metadata URL (`resource_metadata`) and, optionally, the
scopes the request requires.

**2. Discover the authorization server**

The Inspector fetches the server's [protected-resource and
authorization-server
metadata](/specification/2026-07-28/basic/authorization/authorization-server-discovery)
to learn the endpoints and the supported grants.

**3. Register or identify the client**

The Inspector identifies itself to the authorization server through
whichever mechanism is configured: [dynamic client
registration](/specification/2026-07-28/basic/authorization/client-registration#dynamic-client-registration),
a pre-registered static client (`--client-id` / `--client-secret`), a
[Client ID Metadata
Document](/specification/2026-07-28/basic/authorization/client-registration#client-id-metadata-documents)
(`--client-metadata-url`), or an [enterprise-managed
IdP](/extensions/auth/enterprise-managed-authorization).

**4. Authorize in the browser**

The Inspector opens the authorization URL. You sign in and consent.

**5. Receive the callback**

The authorization server redirects to the Inspector's callback URL, carrying
the authorization code.

**6. Exchange and retry**

The code is exchanged for tokens, the tokens are persisted, and the original
connect is retried. For a [mid-session
challenge](#mid-session-re-authorization), the CLI retries the refused
request automatically, and the web client asks you to retry the action.

![](https://mintcdn.com/mcp/gk28X8wi_tbRYzej/images/inspector/auth-connection-info.png?fit=max\&auto=format\&n=gk28X8wi_tbRYzej\&q=85\&s=01a8d11058c2d33e0069b8dec98591b5)

Connection Info after a completed OAuth flow: the authorization status, the dynamically registered client, and the granted scopes.
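Step 1 hinges on two parameters of the `WWW-Authenticate` header. A minimal sketch of reading them, assuming both are sent as quoted strings; `challenge_param`, the URL, and the scope names are hypothetical, and this is not the Inspector's parser:

```bash
# Hypothetical helper: print one quoted parameter from a WWW-Authenticate value.
# Assumption: the value is quoted and contains no escaped quotes.
challenge_param() {
  printf '%s\n' "$1" | sed -n "s/.*[ ,]$2=\"\([^\"]*\)\".*/\1/p"
}

# Hypothetical challenge, as a server might send it with the 401
challenge='Bearer resource_metadata="https://api.example/.well-known/oauth-protected-resource/mcp", scope="files:read files:write"'

challenge_param "$challenge" resource_metadata  # where step 2 starts discovery
challenge_param "$challenge" scope              # prints: files:read files:write
```

A parameter the server left out prints nothing, which is the expected case for the optional scopes.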

## Callback URLs

The web app listens for the OAuth callback on its own URL, while the CLI and TUI deliberately share a second one:

| Surface | Default callback | Why |
| - | - | - |
| **Web** | `<origin you opened the Inspector at>/oauth/callback`, by default `http://127.0.0.1:6274/oauth/callback` | The main app server already has an HTTP listener. Copy the exact value from the **Redirect URI** field in Server Settings. The path can be changed (see below). |
| **CLI** | `http://127.0.0.1:6276/oauth/callback` | A dedicated loopback listener, so it doesn't collide with a running web Inspector. |
| **TUI** | `http://127.0.0.1:6276/oauth/callback` | The same listener as the CLI. |

Before using the CLI or TUI, **register `http://127.0.0.1:6276/oauth/callback`** on any identity provider (IdP) that requires pre-registered redirect URIs. The default is fixed on purpose: you register it once and reuse it.

For the CLI and TUI, override the callback URL with `--callback-url` or `MCP_OAUTH_CALLBACK_URL`.

The web callback always follows the page's origin, so opening the Inspector at `localhost` or at `127.0.0.1` produces different redirect URIs. Its **path** is configurable: when your registration lists a different same-origin path (a Client ID Metadata Document that registers `/callback`, say), set **Client Settings → OAuth Redirect → Callback path**, and the web client sends and listens on `<origin><path>` instead. The path is saved as `oauthCallbackPath` in `client.json`. It must be a plain path starting with `/`, and it must not:

* be `/` itself or `/healthz`,
* start with `/api`, or
* end in a file name with an extension.
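The path rules can be checked before you save the setting. A rough sketch: `valid_callback_path` is hypothetical.

```bash
# Hypothetical check mirroring the documented oauthCallbackPath rules
valid_callback_path() {
  case "$1" in
    / | /healthz | /api*) return 1 ;;  # paths the rules exclude
    /*) ;;                             # starts with a slash: keep checking
    *) return 1 ;;                     # relative path or full URL
  esac
  case "${1##*/}" in
    *.?*) return 1 ;;                  # last segment looks like name.ext
  esac
  return 0
}

for p in /callback /oauth/done / /api/cb /cb.html; do
  if valid_callback_path "$p"; then echo "ok      $p"; else echo "invalid $p"; fi
done
```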

The CLI and TUI listener acts only on the flow in progress. A callback whose `state` belongs to another flow, a repeat callback, or a request to the wrong path is ignored, and the browser gets a page saying sign-in has not finished rather than one claiming it did.

> [!WARNING]
>
> The callback URL **must bind a loopback host**: `localhost`, `127.0.0.0/8`, or
> `[::1]`. The listener receives the authorization code over plaintext `http`,
> so a non-loopback host is rejected with an error and there is no flag to
> override that. If your browser runs on a different machine, forward the
> callback port to it, or complete the login in a web Inspector instead:
> `--print-handoff` (below) prints a `portForwardCmd` for the web Inspector's
> ports.
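A script that builds its own `--callback-url` can apply the loopback rule up front. A minimal sketch, assuming only `http://` URLs without user info are acceptable; `is_loopback_callback` is a hypothetical helper, not the Inspector's own validation:

```bash
# Hypothetical pre-check: succeeds for localhost, 127.0.0.0/8, or [::1]
is_loopback_callback() {
  rest=${1#http://}
  [ "$rest" != "$1" ] || return 1        # assumption: plaintext http only
  hostport=${rest%%/*}
  case "$hostport" in
    *@*) return 1 ;;                     # assumption: reject user info
    \[*) host="${hostport%%]*}]" ;;      # bracketed IPv6 literal
    *) host=${hostport%%:*} ;;           # drop the port
  esac
  case "$host" in
    localhost | '[::1]') return 0 ;;
  esac
  # Dotted-quad address whose first octet is 127
  printf '%s\n' "$host" | grep -Eq '^127(\.[0-9]{1,3}){3}$'
}

if is_loopback_callback http://127.0.0.1:6276/oauth/callback; then echo accepted; fi
```

When the CLI runs on a remote machine, an SSH local forward started from the browser's machine, such as `ssh -L 6276:127.0.0.1:6276 user@vm` (host name hypothetical), keeps the callback on loopback at both ends.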

> [!NOTE]
>
> Redirect URIs must match your registration **exactly**. `http://localhost:6276/...` and `http://127.0.0.1:6276/...` are different URIs to an authorization server, even though they reach the same listener.
>
> Only one process can hold the default port at a time; a second concurrent flow fails with `EADDRINUSE`. Use a different fixed port per instance, or `http://127.0.0.1:0/oauth/callback` for an OS-assigned ephemeral port when your authorization server supports dynamic redirect-URI registration.
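One way to run several flows side by side is to give each CLI instance its own callback port. A sketch using only the flags shown on this page; the `inspect_on_port` wrapper and the `INSPECTOR` variable are hypothetical:

```bash
# Hypothetical: command to run, overridable for a local build
INSPECTOR=${INSPECTOR:-mcp-inspector}

# Hypothetical wrapper: list tools with the callback listener on a chosen port
inspect_on_port() {
  port=$1
  url=$2
  "$INSPECTOR" --cli "$url" --transport http \
    --callback-url "http://127.0.0.1:$port/oauth/callback" \
    --method tools/list
}
```

Call it as `inspect_on_port 6277 https://api.example/mcp`. Because matching is exact, each fixed port needs its own registered redirect URI; passing `0` asks the OS for an ephemeral port instead.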

## Where credentials live

| File | Contents |
| - | - |
| `~/.mcp-inspector/storage/oauth.json` | Non-secret OAuth state (discovery metadata, PKCE verifiers, granted scope, public client ids), keyed by canonicalized server URL. Written owner-only. |
| `~/.mcp-inspector/storage/client.json` | Install-level client settings (client metadata URL, enterprise IdP, web callback path). The same file the web client's **Client Settings** dialog writes. |
| The server's `oauth` block in the [catalog file](/docs/2026-07-28/tools/inspector/configuration#catalog-file-format) | Per-server client id/secret, scopes, the enterprise-managed flag, [DPoP](#dpop-sender-constrained-tokens), and the [step-up](#mid-session-re-authorization) policy. |

The path to `oauth.json` is resolved in order: `MCP_INSPECTOR_OAUTH_STATE_PATH`, then `<MCP_STORAGE_DIR>/oauth.json` (see [Environment variables](/docs/2026-07-28/tools/inspector/configuration#environment-variables)), then the default above. All three clients resolve it the same way. Command-line `--client-id` / `--client-secret` / `--client-metadata-url` override `client.json`.
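The lookup order can be sketched as follows. `oauth_state_path` is a hypothetical helper:

```bash
# Hypothetical helper: print the oauth.json path in the documented order.
oauth_state_path() {
  if [ -n "${MCP_INSPECTOR_OAUTH_STATE_PATH:-}" ]; then
    printf '%s\n' "$MCP_INSPECTOR_OAUTH_STATE_PATH"            # explicit file
  elif [ -n "${MCP_STORAGE_DIR:-}" ]; then
    printf '%s/oauth.json\n' "$MCP_STORAGE_DIR"                # storage directory
  else
    printf '%s/.mcp-inspector/storage/oauth.json\n' "$HOME"    # default
  fi
}

oauth_state_path
```

To see the path the Inspector actually resolved, read `oauthStatePath` from the `--list-stored-auth` output.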

The secrets themselves (access and refresh tokens, client secrets and private keys, registration access tokens, IdP session tokens, and DPoP keys) are not in `oauth.json`. They go to the [secret store](/docs/2026-07-28/tools/inspector/configuration#where-secrets-are-stored), which is the OS keychain when one is reachable. `MCP_INSPECTOR_PERSIST_TOKENS` limits which acquired tokens are kept: `all` (default), `access` (no refresh tokens), or `none` (re-authorize every run). See [Secret store variables](/docs/2026-07-28/tools/inspector/configuration#secret-store-variables).

## Mid-session re-authorization

A server can refuse a *single* request mid-session with a `401` or a `403 insufficient_scope`, and the Inspector handles both without dropping the connection:

* **Re-authorization**: the token expired or was revoked. The Inspector parses the `WWW-Authenticate` challenge (a `DPoP`-scheme challenge is read the same way as a `Bearer` one) and re-runs the flow. The CLI then retries the failed request automatically; the web client asks you to retry the action.
* **Step-up**: the request needs scopes the current token doesn't carry. The Inspector re-authorizes for the union of the held and required scopes, so the new token covers everything the old one did plus the newly required scopes.
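The step-up scope set is a plain union of two space-separated lists. A minimal sketch; `scope_union`, the scope names, and the held-first ordering are assumptions for illustration:

```bash
# Hypothetical helper: merge two space-separated scope lists without duplicates.
# Assumption: held scopes come first, in their original order.
scope_union() {
  printf '%s %s\n' "$1" "$2" | tr ' ' '\n' | awk 'NF && !seen[$0]++' | paste -sd ' ' -
}

held='files:read profile'          # hypothetical scopes on the current token
required='files:read files:write'  # hypothetical scopes from the 403 challenge

scope_union "$held" "$required"    # prints: files:read profile files:write
```

Requesting only `required` would drop `profile`, so calls that worked before the step-up could start failing.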

In the **web** client, re-authorization shows a **Re-authentication required** banner, and step-up opens an **Additional permissions required** dialog listing the scopes, which you confirm with **Authorize**. Each server's **Insufficient-scope response** setting can turn step-up off so the `403` surfaces as an error instead. In the **CLI**, step-up prompts on stderr:

```
Proceed with step-up authorization? [y/N]
```

Answer **y** to continue. Piped input works (`echo y | ...`), as long as it's newline-terminated or stdin closes. **N**, or EOF with no answer, declines. A non-TTY stdin that sends nothing within 5 seconds fails with `auth_required`, which is distinct from an explicit decline. Enterprise-managed step-up re-mints silently, with no prompt.
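To answer the prompt from a script, pipe a newline-terminated reply. A sketch; the wrapper and the `INSPECTOR` variable are hypothetical, and `tools/list` stands in for whichever request triggers the step-up:

```bash
# Hypothetical: command to run, overridable for a local build
INSPECTOR=${INSPECTOR:-mcp-inspector}

# Hypothetical wrapper: feed "y" or "N" to the step-up prompt on stdin.
# printf adds the trailing newline the prompt waits for.
run_with_step_up_answer() {
  answer=$1
  url=$2
  printf '%s\n' "$answer" |
    "$INSPECTOR" --cli "$url" --transport http --method tools/list
}
```

With stdin piped, it is no longer a TTY, so the browser step presumably depends on stderr being one or on `MCP_AUTO_OPEN_ENABLED=true` (see [Non-interactive and CI runs](#non-interactive-and-ci-runs)).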

## DPoP (sender-constrained tokens)

The Inspector can request [DPoP](https://datatracker.ietf.org/doc/html/rfc9449)-bound tokens, as defined for MCP by the experimental [DPoP extension](https://github.com/modelcontextprotocol/ext-auth/blob/main/specification/experimental/dpop.mdx). It is off by default and set per server:

| Client | How to turn it on |
| - | - |
| Web | **Use DPoP (sender-constrained tokens)** in Server Settings → OAuth Settings |
| CLI | `--dpop` |
| mcpdo | `mcpdo connect --dpop` |
| TUI | **X** on the Auth tab |
| File | `"oauth": { "dpop": true }` in the [catalog file](/docs/2026-07-28/tools/inspector/configuration#catalog-file-format) |

With DPoP on, the Inspector generates one ES256 key per server and signs a DPoP proof on every token request. When the authorization server answers with `token_type: DPoP`, the Inspector presents the token under the `DPoP` scheme with a fresh proof on every request to the MCP server, and answers a `use_dpop_nonce` challenge once. If the authorization server ignores the proof and returns Bearer tokens, those tokens are used as usual.
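Two pieces of that behavior, sketched from RFC 9449 rather than from the Inspector's source: the claims a proof carries on a token request, and how `token_type` selects the request headers. The helper names and sample values are hypothetical, and the ES256 signing step is left out.

```bash
# Hypothetical helper: unsigned proof claims for a token request.
# Proofs sent to the MCP server also carry "ath", a hash of the access token.
dpop_claims() {
  method=$1; url=$2; jti=$3; nonce=${4:-}
  htu=${url%%\#*}; htu=${htu%%\?*}   # htu excludes the fragment and query
  printf '{"jti":"%s","htm":"%s","htu":"%s","iat":%s' \
    "$jti" "$method" "$htu" "$(date +%s)"
  [ -z "$nonce" ] || printf ',"nonce":"%s"' "$nonce"  # after use_dpop_nonce
  printf '}\n'
}

# Hypothetical helper: headers for an MCP request, chosen by token_type
auth_headers() {
  case "$1" in
    [Dd][Pp][Oo][Pp]) printf 'Authorization: DPoP %s\nDPoP: %s\n' "$2" "$3" ;;
    *) printf 'Authorization: Bearer %s\n' "$2" ;;
  esac
}

dpop_claims POST 'https://auth.example/token?x=1' id-1 server-nonce
auth_headers DPoP sample-token sample-proof
```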

The key is stored with the tokens and cleared with them: its private half goes to the secret store, never to `oauth.json`, and under `MCP_INSPECTOR_PERSIST_TOKENS=none` it is not persisted at all. The `DPoP` request header is redacted in the Network log like `Authorization`.

## Custom headers on OAuth requests

A server's custom `headers` are also sent on the OAuth requests the Inspector makes to **that server's own origin**: protected-resource and authorization-server discovery, client registration, the code exchange, refresh, and revocation. This keeps a deployment that routes by header (an `X-Environment: staging` selecting a tenant on one hostname) consistent between its MCP endpoint and the OAuth endpoints beside it.

Custom headers are never sent to any other origin: an authorization server elsewhere was named by the server under test, not by you, and custom headers often carry credentials. A header the request already sets is never replaced, and `Authorization`, `Cookie`, and the framing and content-negotiation headers are never copied.
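The copy decision can be sketched as three checks. The helper names are hypothetical, and the sketch leaves out the framing and content-negotiation headers, which are never copied either, since this page does not enumerate them:

```bash
# Hypothetical helper: scheme://host[:port], lowercased, default port dropped
origin_of() {
  url=$(printf '%s' "$1" | tr 'A-Z' 'a-z')
  scheme=${url%%://*}
  rest=${url#*://}
  hostport=${rest%%[/?#]*}
  case "$scheme://$hostport" in
    https://*:443) hostport=${hostport%:443} ;;
    http://*:80) hostport=${hostport%:80} ;;
  esac
  printf '%s://%s\n' "$scheme" "$hostport"
}

# Hypothetical: should_copy_header <server URL> <request URL> <name> [set]
should_copy_header() {
  [ "$(origin_of "$1")" = "$(origin_of "$2")" ] || return 1  # other origin
  [ "${4:-}" != set ] || return 1                            # already present
  case "$(printf '%s' "$3" | tr 'A-Z' 'a-z')" in
    authorization | cookie) return 1 ;;
  esac
  return 0
}

if should_copy_header https://api.example/mcp https://api.example/token X-Environment; then
  echo "copy X-Environment"
fi
```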

## Issuer checks

Authorization-server metadata must carry an `issuer` identical to the issuer URL the metadata was fetched for ([RFC 8414 §3.3](https://datatracker.ietf.org/doc/html/rfc8414#section-3.3)); otherwise discovery fails with `Issuer mismatch in authorization server metadata`. Some providers publish a non-matching issuer on purpose: Microsoft Entra ID's multi-tenant `organizations` and `common` endpoints name a `{tenantid}` template.

For an authorization server you trust, check **Skip issuer metadata validation** in Server Settings → OAuth Settings (`oauth.skipIssuerMetadataValidation` in the catalog file). The setting is per server, is never turned on automatically, and relaxes metadata discovery only: the [RFC 9207](https://datatracker.ietf.org/doc/html/rfc9207) `iss` check on the authorization response still runs.
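A minimal sketch of the RFC 8414 side of this check: the metadata URL is derived from the issuer, and the returned `issuer` is compared as an exact string. The helper names and URLs are hypothetical, and other discovery locations (such as OpenID Connect's) are left out.

```bash
# Hypothetical helper: RFC 8414 inserts the well-known segment before the path
as_metadata_url() {
  issuer=${1%/}                 # drop a terminating slash
  rest=${issuer#https://}
  host=${rest%%/*}
  path=${rest#"$host"}
  printf 'https://%s/.well-known/oauth-authorization-server%s\n' "$host" "$path"
}

# Hypothetical: issuer_ok <expected> <published> [skip validation: true|false]
issuer_ok() {
  [ "${3:-false}" = true ] || [ "$1" = "$2" ]
}

as_metadata_url https://auth.example/common
if ! issuer_ok https://auth.example/common 'https://auth.example/{tenantid}'; then
  echo "issuer mismatch"
fi
```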

## Enterprise-managed authorization

With **enterprise-managed authorization** on for a server (`oauth.enterpriseManaged`), the Inspector signs you in at the enterprise IdP configured in Client Settings, exchanges that sign-in for an Identity Assertion JWT Authorization Grant (ID-JAG) whose audience is the resource authorization server's advertised issuer, and redeems the ID-JAG at the resource authorization server. See the [extension](/extensions/auth/enterprise-managed-authorization) for the protocol.

* **Client authentication at the resource authorization server.** With a **Resource AS Client Private Key** (`oauth.clientPrivateKey`, a PKCS#8 PEM or a private JWK) the redemption uses `private_key_jwt` ([RFC 7523](https://datatracker.ietf.org/doc/html/rfc7523)) and sends no client secret. Otherwise a configured client secret is used, and with neither the client is public. The key is a secret, kept in the secret store like a client secret.
* **Pinning the resource authorization server.** **Resource AS Expected Issuer** (`oauth.expectedIssuer`) limits those client credentials to the authorization server you name. On a mismatch the Inspector stops before the ID-JAG exchange, so no ID-JAG is minted and no client credential is sent. While it is set, **Skip issuer metadata validation** is ignored for the server.
* **Transport rules.** An enterprise-managed token request is refused unless its token endpoint is `https` (a loopback host may use `http`). A redirect is followed only when it stays on the token endpoint's own origin.
* **DPoP.** With [DPoP](#dpop-sender-constrained-tokens) on, the ID-JAG redemption is signed and the resulting token is presented with proofs. The IdP sign-in and the ID-JAG exchange are not signed.
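The pinning and client-authentication rules above combine into a short decision. A sketch only: `redemption_auth` and its output labels other than `private_key_jwt` are hypothetical.

```bash
# Hypothetical: redemption_auth <private key> <secret> <expected issuer> <advertised issuer>
# Prints how the client authenticates when redeeming the ID-JAG.
redemption_auth() {
  key=$1; secret=$2; expected=$3; advertised=$4
  # oauth.expectedIssuer is checked first, before any ID-JAG is minted.
  if [ -n "$expected" ] && [ "$expected" != "$advertised" ]; then
    echo "issuer mismatch: stopping before the ID-JAG exchange" >&2
    return 1
  fi
  if [ -n "$key" ]; then
    echo private_key_jwt   # the key wins; no client secret is sent
  elif [ -n "$secret" ]; then
    echo client_secret
  else
    echo public
  fi
}

redemption_auth key.pem s3cret https://auth.example https://auth.example  # prints: private_key_jwt
```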

## Non-interactive and CI runs

Interactive OAuth requires a TTY on **stdin or stderr**, or [`MCP_AUTO_OPEN_ENABLED=true`](/docs/2026-07-28/tools/inspector/configuration#environment-variables). Redirecting stderr into a pipe, as in `2>&1 | tee`, still works because stdin stays a TTY. With no TTY on either stream and the variable not set to `true`, which is typical of CI, the CLI fails fast with `auth_required` rather than waiting up to fifteen minutes for a callback nobody will complete.
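The same condition can be expressed in shell, which helps a wrapper script predict the outcome. A minimal sketch; `can_run_interactive_oauth` is a hypothetical name:

```bash
# Hypothetical helper: succeeds when interactive OAuth should be allowed.
# -t 0 tests stdin and -t 2 tests stderr for a terminal.
can_run_interactive_oauth() {
  [ -t 0 ] || [ -t 2 ] || [ "${MCP_AUTO_OPEN_ENABLED:-}" = true ]
}

if can_run_interactive_oauth; then
  echo "interactive login possible"
else
  echo "expect auth_required unless a token is stored"
fi
```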

For CI, be explicit:

```bash
mcp-inspector --cli "$URL" --transport http --stored-auth-only --method tools/list
```

`--stored-auth-only` never starts interactive OAuth or step-up, never opens a browser, uses the shared store if a token is there, and fails immediately otherwise.

To see where a flow goes wrong, add `--oauth-debug` (the CLI, or `mcpdo connect`). Each OAuth step is printed to stderr as it happens, even under `--quiet`: the metadata URLs and their statuses, the client registration request and response, the authorization URL, and the token request and response. Tokens, codes, verifiers and client secrets are redacted.
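Because the trace goes to stderr, it can be saved to a file while the method's result stays on stdout. A sketch, assuming the result is written to stdout; `debug_oauth` and the `INSPECTOR` variable are hypothetical:

```bash
# Hypothetical: command to run, overridable for a local build
INSPECTOR=${INSPECTOR:-mcp-inspector}

# Hypothetical wrapper: debug_oauth <server URL> <log file>
# fd 3 keeps the original stdout; stderr goes through tee to the log and screen.
debug_oauth() {
  {
    "$INSPECTOR" --cli "$1" --transport http --oauth-debug \
      --method tools/list 2>&1 1>&3 | tee "$2" >&2
  } 3>&1
}
```

Using `tee` rather than `2>file` keeps stderr prompts, such as the step-up question, visible. The wrapper returns `tee`'s exit status, not the CLI's.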

## Handing off from the web client to the CLI

The common case: a human completed OAuth in the web Inspector on this machine, and now a script wants to use that token.

| Flag | Behavior |
| - | - |
| `--use-stored-auth` | Read the stored auth for `--server-url` and inject `Authorization: Bearer`. When a refresh token is stored, run the refresh grant first and inject the **fresh** token, persisting the rotation. Exits `3` (`no_stored_token`, listing the stored server URLs) when nothing matches. |
| `--wait-for-auth <sec>` | Poll the state file until a token for `--server-url` appears, then inject it. Times out at `<sec>` with exit `3` (`auth_wait_timeout`). Use after handing a login off to a human. |
| `--list-stored-auth` | Print `{ oauthStatePath, storedServerUrls }` and exit without connecting. |
| `--print-handoff` | Print a JSON block (`deepLink`, `portForwardCmd`, `oauthStatePath`, `apiToken`) for `--server-url` and exit; this is everything a remote script needs to drive the browser side. |
| `--relogin` | Delete the stored OAuth for this server URL before connecting, and revoke the grant at the authorization server (skip with `--no-revoke`). HTTP/SSE only. |

A typical remote-VM sequence follows. It assumes a web Inspector is running on the VM with a known `MCP_INSPECTOR_API_TOKEN`, and that the same value is exported in the shell running these commands. Without that variable, the handoff's `deepLink` carries no `autoConnect` token and the web client rejects it.

```bash
# On the VM: print what the human needs in order to complete OAuth in their browser
mcp-inspector --cli --server-url https://api.example/mcp --print-handoff

# Then block until the token lands, and run the call with it
mcp-inspector --cli --transport http --server-url https://api.example/mcp \
  --wait-for-auth 120 --method tools/list
```

The `deepLink` in the handoff block navigates a browser straight to a *connected* Inspector; see [Deep links](/docs/2026-07-28/tools/inspector/web#deep-links).
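A script can try the stored token first and involve a human only when it has to. A sketch built from the flags in the table; the wrapper and the `INSPECTOR` variable are hypothetical, and treating any exit `3` as "hand off to a human" is an assumption:

```bash
# Hypothetical: command to run, overridable for a local build
INSPECTOR=${INSPECTOR:-mcp-inspector}

# Hypothetical wrapper: use stored auth, or fall back to a browser handoff
list_tools_with_handoff() {
  url=$1
  rc=0
  "$INSPECTOR" --cli --transport http --server-url "$url" \
    --use-stored-auth --method tools/list || rc=$?
  # Assumption: exit 3 here means no_stored_token; pass anything else through
  [ "$rc" -eq 3 ] || return "$rc"

  # Show the handoff on stderr so stdout carries only the result
  "$INSPECTOR" --cli --server-url "$url" --print-handoff >&2 || return
  "$INSPECTOR" --cli --transport http --server-url "$url" \
    --wait-for-auth 120 --method tools/list
}
```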

> [!NOTE]
>
> Because the stored entry records no expiry, a stored refresh token is
> used on **every** `--use-stored-auth` run. With rotating (single-use)
> refresh tokens, that opens two narrow failure windows: two concurrent
> invocations against the same state file can race for the token, and a crash
> between a successful refresh and the write-back leaves the rotated token
> unsaved. Both are unlikely; re-authorize in the web client to recover.
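If parallel jobs share one state file, serializing them closes the first window (the race), though not the crash window. A sketch using a `mkdir` lock, which is not an Inspector feature; `with_auth_lock`, `AUTH_LOCK_DIR`, the lock path, and the 60-second limit are all hypothetical:

```bash
# Hypothetical helper: run a command while holding a directory lock.
# mkdir fails if the directory exists, so only one caller holds it at a time.
with_auth_lock() {
  lock=${AUTH_LOCK_DIR:-${TMPDIR:-/tmp}/mcp-inspector-auth.lock}
  tries=0
  until mkdir "$lock" 2>/dev/null; do
    tries=$((tries + 1))
    [ "$tries" -lt 60 ] || { echo "lock busy: $lock" >&2; return 1; }
    sleep 1
  done
  rc=0
  "$@" || rc=$?
  rmdir "$lock"
  return "$rc"
}
```

Prefix each run with it, as in `with_auth_lock mcp-inspector --cli --transport http --server-url "$URL" --use-stored-auth --method tools/list`. A killed job leaves the directory behind, so remove it by hand if callers report the lock as busy.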

## Inspecting auth state

* **Web**: the Connection Info panel shows the authorization status, the client registration type, the client ID, granted scopes, and the access token, and offers **Clear OAuth state and disconnect** for the active server. A server with stored credentials, connected or not, also has a **Clear OAuth** button on its card in the server list, and a **Clear OAuth** icon in the header beside **Disconnect**. Each asks for confirmation, saying whether the grant will be revoked too.
* **TUI**: the **Auth** tab (`a`) shows the same fields, plus the access token's decoded (unverified) claims: issuer, audience, subject, scopes, and issued-at and expiry relative to now. It clears state the same way.
* **CLI**: `--list-stored-auth` shows what's on disk, and `--relogin` revokes and discards the stored auth for a server so the flow starts over.
* **mcpdo**: `mcpdo auth/show <url>` prints the decoded access-token claims (never the token), and `mcpdo auth/clear` clears stored state.
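"Decoded (unverified)" means the claims are read without checking the signature. A minimal sketch, assuming the access token is a JWT (opaque tokens have no claims to decode); `jwt_claims` and the sample token are hypothetical:

```bash
# Hypothetical helper: print a JWT's payload. The signature is NOT verified.
jwt_claims() {
  payload=$(printf '%s' "$1" | cut -d. -f2 | tr '_-' '/+')  # base64url to base64
  case $((${#payload} % 4)) in                              # restore padding
    2) payload="${payload}==" ;;
    3) payload="${payload}=" ;;
  esac
  printf '%s' "$payload" | base64 -d
}

# Hypothetical token with placeholder header and signature segments
claims='{"iss":"https://auth.example","sub":"alice","scope":"files:read"}'
body=$(printf '%s' "$claims" | base64 | tr -d '=\n' | tr '/+' '_-')
jwt_claims "header.$body.signature"; echo
```

Output like this is useful for debugging only; anyone can craft a token with arbitrary claims.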

Clearing in the web client or TUI also revokes the grant at the authorization server ([RFC 7009](https://datatracker.ietf.org/doc/html/rfc7009)) unless the server's **Revoke tokens on clear** setting is off. Revocation uses the authorization-server metadata the OAuth flow stored, including metadata that came from discovery, and a grant is revoked only when the revocation endpoint can be shown to belong to the issuer that minted it. A token bound to a different issuer is never sent to a server that did not issue it: it is cleared locally and reported as not revoked.