# CLI client
Source: https://modelcontextprotocol.io/docs/2026-07-28/tools/inspector/cli

Scripting the MCP Inspector: methods, output formats, exit codes, and CI recipes

Each CLI run connects to a server, invokes the single request you name with `--method`, prints the result, and exits. That makes it a good fit for CI pipelines, shell one-liners, and coding agents that need to verify a server change immediately.

```bash theme={null}
npx @modelcontextprotocol/inspector --cli node build/index.js --method tools/list
```

> [!TIP]
>
> Running several commands against the same server, or a flow that spans one
> session (tasks, subscriptions, elicitation)? The [mcpdo connection
> client](/docs/2026-07-28/tools/inspector/mcpdo) connects once and keeps the
> connection open between commands.

The examples below use the installed `mcp-inspector` binary. Without a global install, replace `mcp-inspector` with `npx @modelcontextprotocol/inspector` in each command, as above.

## Choosing a server

The CLI accepts a positional command (stdio), a URL given positionally or with `--server-url` (HTTP/SSE), or a named server from a catalog or config file:

```bash theme={null}
# stdio: everything positional is the command to spawn
mcp-inspector --cli node build/index.js --method tools/list

# HTTP
mcp-inspector --cli https://api.example.com/mcp --transport http --method tools/list

# From a file
mcp-inspector --cli --config ./mcp.json --server myserver --method tools/list
```

When the server comes from a file, its per-server settings (headers, timeouts, OAuth, [protocol era](/docs/2026-07-28/tools/inspector/protocol-eras), and roots) apply to the connection, resolved exactly as the TUI and web client resolve them. A `--header` flag overrides the file's headers for that run while leaving its timeouts and OAuth in place.
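
A minimal sketch of that override, assuming a hypothetical wrapper named `list_tools_with_token` and a server that expects a bearer token in `Authorization`. The file path and server name are the ones from the example above.

```bash theme={null}
# Hypothetical helper: keep the file's timeouts and OAuth settings,
# but override its headers for this one run.
list_tools_with_token() {
  local token="$1"
  # Assumption: the server reads a bearer token from the Authorization header.
  mcp-inspector --cli --config ./mcp.json --server myserver \
    --header "Authorization: Bearer $token" --method tools/list
}
```

Call it as `list_tools_with_token "$TOKEN"`.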

`MCP_CATALOG_PATH` names the default catalog only when the run has no ad-hoc target and no `--config` file, so exporting it doesn't get in the way of one-off ad-hoc or `--config` runs.

If a server publishes a [Server Card](#server-cards), `--server-card <url>` connects from that card and fills in the URL and headers.

Later examples abbreviate whichever of these forms you use, along with its `--transport` or `--config`/`--server` flags, as `<server>`.

> [!NOTE]
>
> **The config file is the only durable way to give a run its
> [roots](/specification/2026-07-28/client/roots):** there is no roots flag, and
> the CLI has no `roots/set` method. Roots configured for a server are
> advertised at connect, so a server that calls `roots/list` (as
> `@modelcontextprotocol/server-filesystem` does, to learn its allowed
> directories) gets them.

See [Configuration and flags](/docs/2026-07-28/tools/inspector/configuration) for `--catalog` vs. `--config`, the `--` separator, and the shared server-selection flags.

## Methods

| `--method` | Required companions | Notes |
| - | - | - |
| `initialize` | None | Connect-only probe: prints `serverInfo`, `protocolVersion`, `capabilities` and `instructions`. |
| `tools/list` | None | `--strict` turns its schema portability check into a gate (see [CI gates](#ci-gates)). |
| `tools/call` | `--tool-name`, plus optional `--tool-arg` / `--tool-args-json` | `--load` calls it repeatedly (see [Load testing](/docs/2026-07-28/tools/inspector/load-testing)). |
| `resources/list` | None | |
| `resources/read` | `--uri` | |
| `resources/templates/list` | None | |
| `resources/directory/read` | `--uri`, plus optional `--cursor` | One page at a time; pass back the previous page's `nextCursor`. |
| `prompts/list` | None | |
| `prompts/get` | `--prompt-name`, plus optional `--prompt-args` | |
| `logging/setLevel` | `--log-level` | Legacy era only; modern servers opt in per request instead. |
| `skills/list` | None | `--verify` checks the skills returned (see [CI gates](#ci-gates)). |
| `skills/get` | `--uri` | Same `--verify` option. |
| `events/list` | None | Every event type, across all pages (see [Events](#events)). |
| `events/poll` | `--event-name`, plus optional `--event-arg` / `--cursor` | One poll of one event type. |
| `server-card/check` | A card URL, an AI Catalog URL or a domain as the target | Checks how a Server Card is hosted, **without connecting** (see [Server Cards](#server-cards)). |
| `servers/list` | None | Reads the catalog **without connecting** to anything. |
| `servers/show` | `--server` | Same, for one entry. |
| `servers/add` | `--server`, plus a positional target or `--server-url` | Writes the catalog without connecting (see [Editing the catalog](#editing-the-catalog)). |
| `servers/edit` | `--server`, plus what to change | Same. |
| `servers/remove` | `--server` | Same. |
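
Since `resources/directory/read` returns one page per run, a script has to follow the cursor itself. A minimal sketch, assuming `jq` is installed and that `--format json` places the cursor at `.result.nextCursor`. The function name `read_directory` is hypothetical.

```bash theme={null}
# Hypothetical helper: print every page of a directory resource.
# Usage: read_directory <uri> <server args...>
read_directory() {
  local uri="$1"; shift
  local cursor="" page
  while true; do
    local args=(--method resources/directory/read --uri "$uri" --format json)
    # The first request has no cursor; later ones pass back the previous page's.
    if [ -n "$cursor" ]; then args+=(--cursor "$cursor"); fi
    # Stop on the first failure and return the CLI's exit code.
    page=$(mcp-inspector --cli "$@" "${args[@]}") || return
    printf '%s\n' "$page"
    # Assumption: the cursor lives at .result.nextCursor and is absent on the last page.
    cursor=$(jq -r '.result.nextCursor // empty' <<<"$page")
    [ -n "$cursor" ] || break
  done
}
```

Each page is a separate CLI run, so each one opens a new connection.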

Stream- or session-only methods (`logging/tail` and `events/stream`, for example) are rejected, since a process that exits can't hold a stream open.

Each method-specific flag (`--tool-name`, `--uri`, `--cursor`, `--event-name`, `--log-level`, and so on) applies only to the methods that take it. Passing one to any other method isn't silently ignored: it is a usage error (exit `1`) that names the methods the flag belongs to. For example, `--cursor abc --method tools/list` fails instead of returning the first page every time.

With an ad-hoc stdio target, a flag the CLI doesn't define is forwarded to the server command. If it looks like a misspelled Inspector option, the CLI says so on stderr (`warning: --tool-agr was passed to the server; did you mean --tool-arg?`) and still runs.
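
Because the CLI still runs, a CI job may want to treat the warning as a failure. One possible sketch, assuming the warning keeps the wording quoted above (it is prose, not a stable error code). The wrapper name `fail_on_typo` is hypothetical.

```bash theme={null}
# Hypothetical helper: run the CLI, but fail if it warned about a misspelled flag.
fail_on_typo() {
  local err rc=0
  err=$(mktemp)
  mcp-inspector --cli "$@" 2>"$err" || rc=$?
  cat "$err" >&2  # replay stderr so nothing is hidden
  # Assumption: the warning text stays as documented.
  if [ "$rc" -eq 0 ] && grep -q 'was passed to the server; did you mean' "$err"; then
    rc=1
  fi
  rm -f "$err"
  return "$rc"
}
```

A non-zero exit from the CLI is passed through unchanged. Leave `--quiet` off here, since it drops advisory warnings.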

### Passing arguments

`--tool-arg` takes `key=value`, and the tool's input schema decides how each value is typed:

* A property declared `"type": "string"` gets the text as typed: `zip=10001` sends `"10001"` and `version=1.10` sends `"1.10"`.
* A `number`, `integer`, `boolean`, `object` or `array` property is JSON-parsed, so `count=1` sends `1` and `options={"format":"json"}` sends an object. A value that doesn't parse to that type is a usage error (exit `1`) naming the key.
* A key the schema doesn't declare, or one with a union type, is JSON-parsed when it parses and sent as the text when it doesn't.
* `key=` gives an empty value: it is sent as `""` to a string or undeclared property, and is a usage error for a property with a declared non-string type.

Where a value is JSON-parsed, an integer past ±2^53 is refused rather than silently rounded; declare the property a string, or quote the value (`id='"12345678901234567890"'`), to send it as a string.

```bash theme={null}
mcp-inspector --cli <server> --method tools/call --tool-name mytool \
  --tool-arg key=value --tool-arg count=1 --tool-arg 'options={"format":"json"}'
```

`--tool-args-json` takes the whole argument object at once and skips the `key=value` parsing. The schema conversion still applies to string values, so `{"zip":"10001"}` sends the string `"10001"` only when the schema types that property as a string or doesn't declare it. The two flags are mutually exclusive:

```bash theme={null}
mcp-inspector --cli <server> --method tools/call --tool-name mytool \
  --tool-args-json '{"zip":"10001"}'
```
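
When the value comes from a shell variable, building the object with `jq` avoids hand-written quoting. A minimal sketch, assuming `jq` is installed. The wrapper name `call_with_zip` is hypothetical.

```bash theme={null}
# Hypothetical helper. Usage: call_with_zip <zip> <server args...>
call_with_zip() {
  local zip="$1"; shift
  local payload
  # --arg always binds a JSON string and escapes quotes and backslashes in it.
  payload=$(jq -cn --arg zip "$zip" '{zip: $zip}') || return
  mcp-inspector --cli "$@" --method tools/call --tool-name mytool \
    --tool-args-json "$payload"
}
```

For example, `call_with_zip 10001 node build/index.js` passes `{"zip":"10001"}` as the argument object.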

`--prompt-args` takes `key=value` too, but prompt arguments are always strings, so each value is sent verbatim: `price=1.50` sends `"1.50"` and `q=` sends `""`.

## Output

`--format text` (the default) pretty-prints for humans. `--format json` emits a single JSON object on stdout with no banners, so the whole output pipes cleanly:

```bash theme={null}
mcp-inspector --cli <server> --method tools/list --format json | jq '.result.tools[].name'
```

`-q` / `--quiet` reduces a run to its result: the payload on stdout, or the error envelope on stderr on failure. It drops status lines, advisory warnings and a stdio server's own stderr, but keeps anything you explicitly asked for (the `--strict` report, the `--oauth-debug` trace) and any OAuth prompt a human must answer. If a quiet run fails for a reason that isn't obvious, re-run it without `--quiet`.
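
That re-run can be automated. A minimal sketch with a hypothetical wrapper named `quiet_then_verbose`, assuming the request is safe to send twice (a list or read, not a `tools/call` with side effects).

```bash theme={null}
# Hypothetical helper: stay quiet on success, repeat verbosely on failure.
# Assumption: the request is safe to repeat.
quiet_then_verbose() {
  local rc=0
  mcp-inspector --cli "$@" --quiet || rc=$?
  if [ "$rc" -ne 0 ]; then
    echo "exit $rc: re-running without --quiet" >&2
    # The second run is diagnostic only, so all of its output goes to stderr.
    mcp-inspector --cli "$@" >&2 || true
  fi
  return "$rc"  # report the first run's exit code
}
```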

`--output <path>` writes the result to a file instead of stdout. `--output-format json` (the default) writes the whole result, pretty-printed. `--output-format raw` writes the text of its text blocks, or the decoded bytes of a single image, audio or blob block, so an image tool saves as a viewable file; only `tools/call` and `resources/read` have a raw form.

```bash theme={null}
mcp-inspector --cli <server> --method tools/call --tool-name render_chart \
  --output chart.png --output-format raw
```

Everything the CLI prints from a server (tool and server names, descriptions, results, resources, error messages) is terminal-safe. Control characters in human-readable text are replaced with visible stand-ins (ESC shows as `␛`), and JSON output escapes them as `\uXXXX`, so a server can't rewrite your terminal, set your clipboard, or spoof the window title, and the parsed JSON is unchanged.

`--completion bash|zsh|fish` prints a shell completion script for `mcp-inspector` and exits without connecting. For example, `source <(mcp-inspector --cli --completion bash)` loads it into the current Bash session. Regenerate the script after upgrading to pick up new flags.

## Probing MCP Apps

`--app-info` reports whether a tool ships an [MCP App](/extensions/apps/overview) UI (its `ui://` resource, CSP, and permissions) **without calling the tool**, so a pipeline can decide whether it needs a browser before invoking anything:

```bash theme={null}
# One tool -> one JSON line
mcp-inspector --cli <server> --method tools/call --tool-name my_tool --app-info
# {"hasApp":true,"toolName":"my_tool","resourceUri":"ui://...","csp":{...},"permissions":{...}}

# Every tool -> NDJSON, one line each, over a single connection
mcp-inspector --cli <server> --method tools/list --app-info | jq -c 'select(.hasApp)'
```

Exit codes distinguish the outcomes: a tool with an app exits `0`, one with no app exits `2`, and a missing tool exits `5`, so a typo isn't mistaken for "no app". A probe failure (unreadable UI resource, malformed `resourceUri`) is reported in a `resourceError` field rather than aborting, so one bad tool never kills a whole listing.

The CLI can't render an App, so by default it doesn't advertise the MCP Apps extension at `initialize`. A server that exposes its App tools only to clients claiming App support will then look app-less (exit `2`). Add `--advertise-apps` to claim the extension for that run.
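
A pipeline can turn those exit codes into a decision. A minimal sketch, where the function name `app_status` and the labels it prints are hypothetical:

```bash theme={null}
# Hypothetical helper. Usage: app_status <tool> <server args...>
app_status() {
  local tool="$1"; shift
  local rc=0
  # --advertise-apps keeps App-gated tools from looking app-less.
  mcp-inspector --cli "$@" --method tools/call --tool-name "$tool" \
    --app-info --advertise-apps > /dev/null || rc=$?
  case "$rc" in
    0) echo "app" ;;
    2) echo "no-app" ;;        # an expected outcome, so the function succeeds
    *) return "$rc" ;;         # 5 (such as a missing tool) and the rest stay failures
  esac
}
```

A job could then start a browser only when `app_status my_tool node build/index.js` prints `app`.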

> [!NOTE]
>
> `tools/list --app-info` always emits NDJSON (one line per tool) regardless of
> `--format`; `--format json` reshapes only the single-tool output of
> `tools/call --app-info`.

## Events

The [Events extension](/extensions/events/overview) (`io.modelcontextprotocol/events`) exists only on the 2026-07-28 protocol and later, so it needs `--protocol-era modern` (or a catalog entry with `protocolEra: "modern"`). Against a server that doesn't advertise it, or on a legacy connection, both methods fail with exit `1` and code `events_unsupported` without sending anything.

```bash theme={null}
# Every event type, across all pages
mcp-inspector --cli https://example.com/mcp --protocol-era modern --method events/list

# One poll: prints the events, the cursor to pass back next time,
# hasMore (poll again now) and nextPollMs (when to poll next)
mcp-inspector --cli https://example.com/mcp --protocol-era modern \
  --method events/poll --event-name deploy.completed \
  --event-arg region=us-west1 --cursor "$CURSOR"
```

`events/list` reports, under `excluded`, any type it left out because its `x-mcp-header` annotations are invalid. `events/poll` is a single request, not a poll loop: a script drives the loop by passing each result's `cursor` back as `--cursor`. Without `--cursor` the poll starts from now, so it returns nothing that happened before it. `--event-arg` values are JSON-parsed when they parse and sent as text when they don't. An unknown name, an excluded type, or a type that doesn't offer poll delivery is a usage error (exit `1`).
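
A minimal sketch of such a loop. It assumes `jq` is installed, that `--format json` nests the fields under `.result` (`events`, `cursor`, `hasMore`, `nextPollMs`), and that `nextPollMs` is an integer delay in milliseconds. The function name `poll_events` and the one-second fallback are hypothetical.

```bash theme={null}
# Hypothetical helper. Usage: poll_events <url> <event-name> <max-polls> [cursor]
poll_events() {
  local url="$1" name="$2" max="$3" cursor="${4:-}"
  local i out wait_ms
  for ((i = 1; i <= max; i++)); do
    local args=(--protocol-era modern --method events/poll --event-name "$name" --format json)
    if [ -n "$cursor" ]; then args+=(--cursor "$cursor"); fi
    out=$(mcp-inspector --cli "$url" "${args[@]}") || return
    # Assumption: the .result.* paths below match the JSON output.
    jq -c '.result.events[]?' <<<"$out"  # one event per line
    # Keep the previous cursor if the result carries none.
    cursor=$(jq -r --arg prev "$cursor" '.result.cursor // $prev' <<<"$out")
    # Poll again at once when hasMore is true; otherwise wait, rounded up to whole seconds.
    if [ "$i" -lt "$max" ] && [ "$(jq -r '.result.hasMore' <<<"$out")" != "true" ]; then
      wait_ms=$(jq -r '.result.nextPollMs // 1000' <<<"$out")
      sleep "$(( (wait_ms + 999) / 1000 ))"
    fi
  done
  echo "resume with --cursor $cursor" >&2
}
```

Saving the final cursor lets the next invocation continue where this one stopped instead of starting from now.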

Push delivery (`events/stream`) is a long-lived subscription, so it isn't a one-shot method; use [`mcpdo events/stream`](/docs/2026-07-28/tools/inspector/mcpdo#events) instead.

## Server Cards

A [Server Card](/seps/2127-mcp-server-cards) (SEP-2127) describes a remote server's URL, headers and protocol versions in a JSON document at `<mcp-url>/server-card`. The CLI can connect from one, and can check how one is hosted.

### Connecting from a card

`--server-card <url>` connects to the server a card describes, so its URL and headers don't have to be copied by hand. The URL is a card URL, or an MCP endpoint URL, in which case its reserved `<url>/server-card` is tried. The card's remote replaces `--server-url` and the positional target, so `--server-card` can't be combined with either, nor with `--server`, `--config`, `--catalog`, or a method that makes no connection (`servers/*`, `server-card/check`).

The inputs the remote declares come from two flags:

* **`--header "<name>: <value>"`** fills a header the card leaves for you to fill. Header names match case-insensitively.
* **`--card-var <key>=<value>`** (repeatable) fills everything else: URL `{var}` templates, and the variables inside a header the card fixes.

```bash theme={null}
mcp-inspector --cli --server-card https://example.com/mcp/server-card \
  --header "X-Api-Key: $API_KEY" --card-var region=eu --method tools/list
```

* **Invalid input:** a required input that isn't given fails the run with exit `1`, naming every missing input and the flag that gives it. A value outside the card's `choices`, or a `--card-var` the remote doesn't declare, fails the same way. A value the card declares secret is masked as `********` in these errors and in the [error envelope](#exit-codes-and-error-envelopes) of any later failure, even when it sits in the URL path.
* **Extra headers:** a `--header` the card doesn't declare is still sent. A `--header` with the same name as a header the card fixes replaces it, and that header's template variables are then not asked for.
* **Several remotes:** without `--transport`, the first remote is used. `--transport http` or `--transport sse` picks the first remote of that type, and exits `1` if the card has none.
* **No card found:** if neither the URL nor its `/server-card` location has a card, the run exits `1` with code `usage`, listing the URLs it tried.
* **Card lookup failed:** a network error, a server error, or no answer within `--connect-timeout` exits `4` with code `server_card_unavailable`. An address the destination guard refuses exits `12` with code `fetch_refused`.
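
Of these outcomes, only exit `4` is likely to be transient, so a script might retry that code alone. A minimal sketch; the function name `list_tools_from_card`, the three attempts and the delays are assumptions.

```bash theme={null}
# Hypothetical helper. Usage: list_tools_from_card <card-url> [--header ... --card-var ...]
list_tools_from_card() {
  local card="$1"; shift
  local attempt rc
  for attempt in 1 2 3; do  # assumption: three attempts are enough
    rc=0
    mcp-inspector --cli --server-card "$card" "$@" --method tools/list || rc=$?
    # Success, bad input (1), a refused destination (12) and the rest return at once.
    [ "$rc" -eq 4 ] || return "$rc"
    if [ "$attempt" -lt 3 ]; then sleep "$attempt"; fi  # wait 1 s, then 2 s
  done
  return 4
}
```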

Discovery from a domain's AI Catalog isn't offered here, because choosing a catalog entry needs the web client's picker.

### Checking how a card is hosted

`--method server-card/check <target>` runs the [hosting checks](/docs/2026-07-28/tools/inspector/web#hosting-checks) and prints a per-check report without connecting to the server. The target is a card URL, an AI Catalog URL (any URL ending in `/.well-known/ai-catalog.json`), or a bare domain, whose catalog is looked up at `https://<domain>/.well-known/ai-catalog.json`. The first 20 cards a catalog lists are checked in turn, and any beyond them are reported as skipped.

```bash theme={null}
mcp-inspector --cli --method server-card/check https://example.com/mcp/server-card
mcp-inspector --cli --method server-card/check example.com --format json
```

For a local card served over plain HTTP that doesn't expose its `ETag` to browsers, the report reads:

```text theme={null}
Server Card hosting checks: http://localhost:3000/mcp/server-card
11 passed · 1 warning · 1 failed · 1 skipped

Document
  ✓ Reachable          200 on a plain GET
  ✓ Schema             Valid against the v1 Server Card schema
  ✓ Media type         application/mcp-server-card+json
  ⚠ HTTPS              Served over plain HTTP: local development only

CORS preflight
  ✓ Status             204
  ✓ Allow-Origin       *
  ✓ Allow-Methods      GET, HEAD, OPTIONS
  ✓ Allow-Headers      content-type, if-none-match (both requested)

CORS on GET
  ✓ Allow-Origin       *
  ✗ Expose-Headers     Missing ETag, so browser clients can't revalidate

Caching
  ✓ Cache-Control      public, max-age=3600
  ✓ ETag               "880bfa7d"
  ✓ 304 on revalidate  If-None-Match: "880bfa7d" → 304 Not Modified

Consistency
  – Live connection    Connect to compare the card with the live server

Requests
  GET http://localhost:3000/mcp/server-card → 200 · Plain GET
  OPTIONS http://localhost:3000/mcp/server-card → 204 · CORS preflight
  GET http://localhost:3000/mcp/server-card → 200 · GET with Origin
  GET http://localhost:3000/mcp/server-card → 304 · Revalidate
```

The groups are Document, CORS preflight, CORS on GET, Caching and Consistency. Consistency is always skipped here, because nothing is connected, and the web client's browser probe has no CLI equivalent. A `400`, `404`, `405`, `406` or `410` response means no card is offered, and the remaining checks are skipped. Skipped checks aren't failures, so that run exits `0`: in CI, a missing card or a mistyped URL passes unless you also check the report.

The run exits `15` (`server_card_check_failed`) when any check fails. Warnings, such as a wrong media type, plain HTTP or a different `Cache-Control`, don't fail it. The report goes to stdout only, so `--output` is refused; redirect stdout instead.
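
One way to stop a missing card from passing is to require the schema check's success line in the text report. A minimal sketch for a single card URL, assuming that line keeps the wording from the sample report. The function name `require_card` is hypothetical.

```bash theme={null}
# Hypothetical helper. Usage: require_card <card-url>
require_card() {
  local report rc=0
  report=$(mcp-inspector --cli --method server-card/check "$1") || rc=$?
  printf '%s\n' "$report"
  [ "$rc" -eq 0 ] || return "$rc"  # a failed check (15) or any other error
  # Assumption: this text appears only when a card was fetched and validated.
  if ! grep -q 'Valid against the v1 Server Card schema' <<<"$report"; then
    echo "no valid card found at $1" >&2
    return 1
  fi
}
```

For a catalog target, one valid card would satisfy the `grep`, so this check is too weak there.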

## Load testing a tool

`--load` calls one tool, or a weighted mix of tools, resources and prompts, repeatedly and concurrently, and prints a latency and error-rate summary in place of a result. [Load testing](/docs/2026-07-28/tools/inspector/load-testing) covers every flag, the summary's fields, thresholds for CI and the other run modes.

```bash theme={null}
# 20 calls in flight for 30 seconds; fail the job if p99 is above 250 ms
mcp-inspector --cli <server> --method tools/call --tool-name search \
  --tool-arg query=mcp --load --load-concurrency 20 --load-duration 30 --load-max-p99 250
```

A completed run exits `0` whatever its error rate, unless it breaches a threshold or baseline you set, in which case it exits `10`. Ctrl+C prints the summary of what completed and exits `130`.
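
A latency limit alone says nothing about failed calls, so a job may want an error-rate limit as well. A minimal sketch with a hypothetical wrapper named `load_gate`, assuming `--load-max-error-rate 0` means that no failed call is tolerated.

```bash theme={null}
# Hypothetical helper. Usage: load_gate <server args...> --method tools/call --tool-name <tool>
load_gate() {
  local rc=0
  # Assumption: an error-rate limit of 0 fails the run on any failed call.
  mcp-inspector --cli "$@" --load --load-concurrency 20 --load-duration 30 \
    --load-max-p99 250 --load-max-error-rate 0 || rc=$?
  case "$rc" in
    0)   echo "load: within limits" >&2 ;;
    10)  echo "load: limit breached" >&2 ;;
    130) echo "load: interrupted, summary is partial" >&2 ;;
    *)   echo "load: run failed (exit $rc)" >&2 ;;
  esac
  return "$rc"
}
```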

## Exit codes and error envelopes

Every non-zero exit maps to a stable failure class, so a caller can branch on *why* without scraping prose:

| Code | Meaning |
| - | - |
| `0` | Success. |
| `1` | The command line was refused (`usage`: a malformed or wrongly typed `--tool-arg`, invalid JSON, a missing, unknown or conflicting flag, an unsupported URL scheme), or something unexpected broke (`error`). A refusal with a more specific code keeps it, such as `store_unavailable` for an unreadable secret store or `events_unsupported`. |
| `2` | No MCP App found on the tool (`--app-info` probe). |
| `3` | Authentication failed or is required: a 401/403 or SDK authorization error (`auth_required`), an OAuth error from the authorization server (`oauth_error`, such as a declined consent or `invalid_grant`), no OAuth callback before the deadline (`oauth_timeout`), a declined step-up (`step_up_declined`), or a re-authorization that still lacks the required scopes (`insufficient_scope`). |
| `4` | Server unreachable (DNS, connection refused, timeout, `fetch failed`), or a `--server-card` card that couldn't be fetched (`server_card_unavailable`). |
| `5` | The server said no: `tools/call` returned `isError: true` (`tool_is_error`), the tool wasn't found (`tool_not_found`), or the server answered with a JSON-RPC error (`server_error`, such as an unknown prompt or a method the server lacks). |
| `6` | `--strict` found an error-severity tool-schema portability problem. |
| `7` | `--verify` found a skill that violates SEP-2640 (conformance, digest, or size mismatch). |
| `8` | `--verify` couldn't check every skill within its read bounds. |
| `9` | `--verify --require-digests` found a skill that advertises no digests. |
| `10` | A `--load` run breached a [threshold](/docs/2026-07-28/tools/inspector/load-testing#thresholds) or its [baseline](/docs/2026-07-28/tools/inspector/load-testing#comparing-against-a-baseline) budget. The summary is printed first, and the envelope `code` names the check, such as `load_p99_exceeded` or `load_regression`. |
| `11` | The server answered HTTP 429 (envelope `code` `rate_limited`). The envelope also carries `method`, plus `retryAfter` (the `Retry-After` header as sent) and `retryAfterMs` when the server sent one that parses. |
| `12` | The destination guard refused a URL (`fetch_refused`): a link-local or cloud-metadata address, a non-http(s) scheme, or a redirect it won't follow. Unlike `4`, a retry repeats it. |
| `13` | `skills/list --verify` had nothing to verify (`skills_empty`): the server returned an empty catalog. Non-zero because "verified" over no skills would be a false pass. |
| `14` | A stdio server never came up (`server_exited`): its command couldn't be spawned, or it exited before answering. Its own stderr, printed above the envelope, is the diagnosis. |
| `15` | `server-card/check` found a failing [hosting check](#checking-how-a-card-is-hosted) (`server_card_check_failed`): an unreachable card, a schema error, or missing CORS headers. The report is printed first. Warnings don't fail the run. |
| `130` | A `--load` run was interrupted by Ctrl+C or SIGTERM (envelope `code` `interrupted`). The summary of what completed is printed first. |

On any non-zero exit the CLI also writes a **single JSON line to stderr**, shown pretty-printed here for readability:

```json theme={null}
{
  "error": {
    "code": "auth_required",
    "message": "Unauthorized",
    "status": 401,
    "url": "https://api.example/mcp"
  }
}
```

The envelope always carries `code` and `message`, plus `cause` (the underlying error, such as a DNS failure), `status` (the HTTP status) and `url` when known. Query-string secrets in a URL are redacted. `code` is a stable name for the failure: `usage`, `auth_required`, `oauth_error`, `unreachable`, `fetch_refused`, `server_exited`, `tool_not_found`, `tool_is_error`, `server_error`, `no_app`, `schema_unportable`, `store_unavailable`, `rate_limited`, `server_card_unavailable`, `server_card_check_failed`, or the catch-all `error`, among others.

Some envelopes lift structured fields out of `message` so a script can branch on them: a `server_error` carries the server's `jsonRpcCode` (and `jsonRpcData` when sent), and an `oauth_error` carries the authorization server's `oauthError` and `oauthErrorDescription`.

Because it's one line, a caller can parse it with `2>&1 | tail -1 | jq .error`.
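
As an example of branching on a structured field, a script can honor a rate limit before retrying. A minimal sketch, assuming `jq` is installed and that the delay sits at `.error.retryAfterMs` as an integer. The function name `retry_on_429`, the single retry and the one-second fallback are hypothetical choices.

```bash theme={null}
# Hypothetical helper: retry once after an HTTP 429 (exit 11).
retry_on_429() {
  local err rc=0 wait_ms
  err=$(mktemp)
  mcp-inspector --cli "$@" 2>"$err" || rc=$?
  cat "$err" >&2  # replay stderr from the first attempt
  if [ "$rc" -eq 11 ]; then
    # Assumption: the envelope is the last stderr line, with the delay under .error.
    wait_ms=$(tail -n 1 "$err" | jq -r '.error.retryAfterMs // 1000')
    sleep "$(( (wait_ms + 999) / 1000 ))"  # round up to whole seconds
    rc=0
    mcp-inspector --cli "$@" || rc=$?
  fi
  rm -f "$err"
  return "$rc"
}
```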

A `tools/call` that returns `isError: true` still prints its payload, but exits `5`, so an `&&` chain doesn't proceed on a failed call.

## Authorization in scripts

By default the CLI runs the same loopback OAuth flow as the TUI: it opens a browser and waits on a localhost callback that a CI job can't complete. Two flags make non-interactive runs predictable:

* `--stored-auth-only`: never start interactive OAuth or step-up, and never auto-open a browser. Use tokens from the shared store if present, otherwise fail immediately with `auth_required`. This is the flag CI wants.
* `--use-stored-auth`: reuse a token that the web Inspector already obtained on this machine, refreshing it first when a refresh token is stored. It looks the token up by URL, so it requires `--server-url`.

Without either, and with no TTY on stdin or stderr, the CLI fails fast with `auth_required` rather than hanging for fifteen minutes on a callback nobody will complete.

Three more flags help when a sign-in misbehaves or a server needs more than a bearer token:

* `--oauth-debug`: print each OAuth step to stderr as it runs (protected-resource and authorization-server metadata, client registration, the authorization URL, and the token request and response), one `[oauth]` line per request and response, so the step that broke is the last one printed. Tokens, codes, PKCE verifiers and client secrets are redacted. A run whose stored token is still valid makes no OAuth requests; add `--relogin` to trace a fresh sign-in.
* `--relogin`: delete this server's stored OAuth state before connecting. It also revokes the grant at the authorization server when one advertises a revocation endpoint; add `--no-revoke` to skip that.
* `--dpop`: sender-constrain the server's tokens with [DPoP](https://datatracker.ietf.org/doc/html/rfc9449) for this run. This flag is the only way to turn DPoP on for an ad-hoc `--server-url`; a catalog entry's `oauth.dpop` applies on its own. It is refused with `--use-stored-auth`, which injects a plain bearer token; use `--stored-auth-only --dpop` to present a stored token with proofs instead.
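
A minimal sketch of a non-interactive DPoP run, assuming an HTTP server and a token already in the shared store. The wrapper name `dpop_run` and its hint message are hypothetical.

```bash theme={null}
# Hypothetical helper. Usage: dpop_run <url> --method <method> [flags...]
dpop_run() {
  local url="$1"; shift
  local rc=0
  # --stored-auth-only never opens a browser; --dpop adds proofs to the stored token.
  mcp-inspector --cli --server-url "$url" --transport http \
    --stored-auth-only --dpop "$@" || rc=$?
  if [ "$rc" -eq 3 ]; then
    echo "authentication failed for $url: sign in interactively, then retry" >&2
  fi
  return "$rc"
}
```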

See [Authorization](/docs/2026-07-28/tools/inspector/authorization) for the full flow, the web-to-CLI handoff, and `--print-handoff`.

## Recipes

### Verify a server in CI

```bash theme={null}
set -euo pipefail

# Fail the build if the server can't be reached or doesn't expose the tool
mcp-inspector --cli --config ./ci-servers.json --server my-server \
  --stored-auth-only --method tools/list --format json \
  | jq -e '.result.tools | map(.name) | index("get_weather")' > /dev/null
```

### CI gates

These flags turn a check into a non-zero exit, each with its own code so a job can tell the failures apart:

* `--strict` (with `tools/list`): reports tool-schema portability problems in full on stderr (path, issue, suggested fix) and exits `6` if any is error-severity. Without it, `tools/list` prints only a one-line count. Under `--format json` the findings are folded into the output as `schemaFindings`.
* `--verify` (with `skills/list` or `skills/get`): runs the SEP-2640 conformance, digest and frontmatter checks, writes one JSON report per skill on stdout, and exits `7` on a violation, `8` when the read bounds stopped it before every skill was checked, or `13` when `skills/list` returned no skills to check. `--skill-catalog-max-skills` and `--skill-catalog-max-bytes` set those bounds.
* `--require-digests` (with `--verify`): exits `9` for a skill that advertises no digests, instead of reporting it as unverifiable and exiting `0`.
* `--load-max-error-rate`, `--load-max-p50`, `--load-max-p95`, `--load-max-p99` and `--load-min-throughput` (with `--load`): print the load run's summary, then exit `10` when the run breaches the limit. `--load-baseline` with `--load-max-regression` does the same for a run worse than a saved one. See [Thresholds](/docs/2026-07-28/tools/inspector/load-testing#thresholds) and [Comparing against a baseline](/docs/2026-07-28/tools/inspector/load-testing#comparing-against-a-baseline).

```bash theme={null}
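# Exits 6 on an error-severity schema problem; the report is on stderr
mcp-inspector --cli <server> --method tools/list --strict > /dev/null
# Exits 7, 8, 9 or 13, depending on which skill check failed
mcp-inspector --cli <server> --method skills/list --verify --require-digests
# Exits 10 if p99 over 200 requests is above 500 ms
mcp-inspector --cli <server> --method tools/call --tool-name get_weather --load --load-requests 200 --load-max-p99 500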
```
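
Under `set -e` the first failing gate hides the rest. A minimal sketch that runs two of the gates to completion and names each result; the function names `describe_exit` and `run_gates` and the labels are hypothetical.

```bash theme={null}
# Hypothetical helper: map a gate's exit code to a short label.
describe_exit() {
  case "$1" in
    0)  echo "pass" ;;
    6)  echo "schema not portable" ;;
    7)  echo "skill violates SEP-2640" ;;
    8)  echo "read bounds reached" ;;
    9)  echo "skill has no digests" ;;
    13) echo "no skills to verify" ;;
    *)  echo "failed (exit $1)" ;;
  esac
}

# Hypothetical helper. Usage: run_gates <server args...>
run_gates() {
  local failed=0 rc gate
  for gate in "tools/list --strict" "skills/list --verify --require-digests"; do
    rc=0
    # $gate is unquoted on purpose so it splits into the method and its flags.
    mcp-inspector --cli "$@" --method $gate > /dev/null || rc=$?
    printf '%s: %s\n' "$gate" "$(describe_exit "$rc")"
    [ "$rc" -eq 0 ] || failed=1
  done
  return "$failed"
}
```

This version discards stdout, including the per-skill reports; redirect it to a file to keep them as a build artifact.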

### Branch on the failure class

```bash theme={null}
if out=$(mcp-inspector --cli "$URL" --transport http --method tools/list 2>err.json); then
  echo "$out"
else
  case $? in
    3) echo "needs auth: run the web inspector once to sign in" ;;
    4) echo "server unreachable" ;;
    *) jq .error < err.json ;;
  esac
fi
```

### Smoke-test every tool that has a UI

```bash theme={null}
mcp-inspector --cli "$URL" --transport http --method tools/list --app-info \
  | jq -r 'select(.hasApp) | .toolName'
```

### Inspect a catalog without connecting

```bash theme={null}
mcp-inspector --cli --catalog ~/.mcp-inspector/mcp.json --method servers/list
mcp-inspector --cli --catalog ~/.mcp-inspector/mcp.json --method servers/show --server my-server
```
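
Before sharing that output, a filter can mask the credential-bearing parts of URLs. A best-effort sketch using `sed -E`; the name `scrub_urls` is hypothetical, and it assumes a URL ends at whitespace or a double quote.

```bash theme={null}
# Hypothetical filter: mask userinfo and query strings in http(s) URLs on stdin.
# Assumption: a URL ends at whitespace or a double quote.
scrub_urls() {
  sed -E \
    -e 's#(https?://)[^/?"[:space:]]+@#\1REDACTED@#g' \
    -e 's#(https?://[^?"[:space:]]*)\?[^"[:space:]]*#\1?REDACTED#g'
}
```

Pipe the command through it (`mcp-inspector --cli --method servers/show --server my-server | scrub_urls`). It doesn't recognize secrets in URL paths or plain arguments, so review the result by eye.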

> [!WARNING]
>
> `servers/show` redacts secret-bearing fields (`env` values, sensitive headers,
> OAuth client secrets), but it does **not** scrub credentials embedded in a
> server `url` (userinfo or query tokens) or in stdio `args`. Treat raw URL and
> `detail` fields as sensitive before pasting them into an issue.

### Editing the catalog

`servers/add`, `servers/edit`, and `servers/remove` write the catalog without connecting to anything. They go through the same code as the web client's server list, so `env` values and client secrets land in the [secret store](/docs/2026-07-28/tools/inspector/configuration#where-secrets-are-stored) exactly as they would from the UI, and a running web client picks up the change.

```bash theme={null}
# Add: the positional target or --server-url describes the entry, not a server to connect to
mcp-inspector --cli node build/index.js -e API_KEY=secret --method servers/add --server my-server

# Edit: change the target, -e, --cwd, --header, or --protocol-era, turn on --dpop, or rename it
mcp-inspector --cli --method servers/edit --server my-server --rename my-renamed-server

# Remove the entry and its stored secrets
mcp-inspector --cli --method servers/remove --server my-renamed-server
```

Only the writable catalog (`--catalog`, `MCP_CATALOG_PATH`, or the default) can be written; `--config` is refused. With an in-memory secret store, a write that supplies `-e` values is refused, and so is a `--rename`, since the secrets would be lost when the run exits.

## Proxies

Connections to remote HTTP/SSE servers honor the conventional proxy variables: `HTTPS_PROXY` / `HTTP_PROXY` (and their lowercase forms) select the proxy and `NO_PROXY` exempts hosts. No Inspector-specific flag is needed, and the proxy agent is loaded lazily, so runs without a proxy incur no overhead. The same applies to the web client's backend.
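
A minimal sketch that sets the variables for one run without exporting them to the rest of the shell. The function name `via_proxy`, the proxy address and the exempt hosts are placeholders.

```bash theme={null}
# Hypothetical helper: route one run through a proxy.
via_proxy() {
  # Placeholder values; the assignments apply only to this command.
  HTTPS_PROXY="http://proxy.example.com:3128" NO_PROXY="localhost,127.0.0.1" \
    mcp-inspector --cli "$@"
}
```

For example: `via_proxy https://api.example.com/mcp --transport http --method tools/list`.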