# Configuration and flags
Source: https://modelcontextprotocol.io/docs/2026-07-28/tools/inspector/configuration

Catalog vs. config files, which client owns which flag, and every environment variable

The `mcp-inspector` binary is a launcher: it handles two things itself (the client-selection flag and its own help) and forwards every other argument to one of three clients (web, CLI, or TUI). Each client defines its own flags, so a flag that works in one can be unknown to another (`--method`, for example, is CLI-only). This page groups flags and environment variables by the client that owns them.

## The launcher owns exactly two things

| Flag | Behavior |
| - | - |
| `--web` / `--cli` / `--tui` | Selects the client, `--web` by default. Passing more than one fails with `Specify at most one of --web, --cli, or --tui.` Launcher flags must come first: parsing stops at the first argument the launcher does not own, and everything from that point on is forwarded to the client unchanged. |
| `-h` / `--help` | With no mode flag, prints the launcher's own help and exits. With a mode flag it is forwarded, so `mcp-inspector --cli --help` prints the CLI's help. |
| `-V` / `--version` | Listed in the launcher's help, but the launcher does not act on it. The flag is forwarded to the selected client, which prints the Inspector version, so `mcp-inspector -V` prints it through the web client and `mcp-inspector --cli -V` through the CLI. |

The launcher acts only on the mode flag and on help requested without one. Every flag below belongs to a client.
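
Because parsing stops at the first argument the launcher does not own, the position of a mode flag matters. The sketch below models that rule; it is not the launcher's source. The function name and output format are hypothetical.

```bash theme={null}
# Hypothetical model of the launcher's argument handling.
split_launcher_args() (
  mode=""
  while [ "$#" -gt 0 ]; do
    case "$1" in
      --web|--cli|--tui)
        if [ -n "$mode" ]; then
          echo "Specify at most one of --web, --cli, or --tui." >&2
          exit 1
        fi
        mode="${1#--}"
        shift
        ;;
      *) break ;; # first argument the launcher does not own: stop parsing
    esac
  done
  # With no mode flag, -h/--help anywhere stays with the launcher.
  if [ -z "$mode" ]; then
    for arg in "$@"; do
      case "$arg" in
        -h|--help) echo "launcher help"; exit 0 ;;
      esac
    done
  fi
  printf 'client=%s forwarded=%s\n' "${mode:-web}" "$*"
)

split_launcher_args --cli --help               # client=cli forwarded=--help
split_launcher_args node build/index.js --cli  # client=web forwarded=node build/index.js --cli
```

In the second call `--cli` comes too late, so it is forwarded to the web client instead of selecting the CLI.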

> [!NOTE]
>
> The package also installs a second, separate bin, `mcpdo`, the experimental
> [connection client](/docs/2026-07-28/tools/inspector/mcpdo). It is not reached
> through the launcher and takes no mode flag.

## Choosing servers

### `--catalog` vs. `--config`

The CLI and TUI resolve `--catalog` and `--config` through the same shared code, and the web client applies the same rules, so each flag means the same thing in all three. The table below shows how the two flags differ from each other.

| | `--catalog <path>` | `--config <path>` |
| - | - | - |
| **Writable?** | Yes, the Inspector's own server list. | No. Served as-is, never written, seeded, or migrated. |
| **Missing file?** | Created and seeded (see below). | **Errors.** |
| **Default** | `~/.mcp-inspector/mcp.json`, or the `MCP_CATALOG_PATH` environment variable. | None; you must pass it. |
| **Editable in the web UI?** | Yes. | No. |
| **Use it for** | Your own working set of servers. | A read-only session against someone else's config file. |

The two are **mutually exclusive**, and neither combines with an ad-hoc target. All three clients reject passing both in the same way. The web client is stricter in one respect: it also rejects `--header` and `--protocol-era` alongside a file, whereas the CLI and TUI apply them on top of the file's settings.
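
These combination rules can be sketched as a small check. The function, its positional arguments, and its messages are hypothetical; the clients' real error text may differ.

```bash theme={null}
# Hypothetical helper. Arguments: client, --catalog value, --config value,
# ad-hoc target, and "yes" if --header or --protocol-era was passed.
# Pass "" for anything that was not given.
check_selection() (
  client=$1 catalog=$2 config=$3 target=$4 override=$5
  file="$catalog$config" # non-empty when either file flag is present
  if [ -n "$catalog" ] && [ -n "$config" ]; then
    echo "rejected: --catalog with --config"
  elif [ -n "$file" ] && [ -n "$target" ]; then
    echo "rejected: file with ad-hoc target"
  elif [ "$client" = web ] && [ -n "$file" ] && [ -n "$override" ]; then
    echo "rejected: override with file on web"
  else
    echo "ok"
  fi
)

check_selection cli "" team.json "" yes  # ok
check_selection web "" team.json "" yes  # rejected: override with file on web
```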

> [!NOTE]
>
> **What a freshly seeded catalog contains depends on the client.** The web backend seeds three sample servers, so a first launch has something to connect to immediately:
>
> ```json theme={null}
> {
>   "mcpServers": {
>     "filesystem-server-default": {
>       "type": "stdio",
>       "command": "npx",
>       "args": ["-y", "@modelcontextprotocol/server-filesystem", "/tmp"]
>     },
>     "everything-server-default": {
>       "type": "stdio",
>       "command": "npx",
>       "args": ["-y", "@modelcontextprotocol/server-everything"]
>     },
>     "example-server-default": {
>       "type": "streamable-http",
>       "url": "https://example-server.modelcontextprotocol.io/mcp"
>     }
>   }
> }
> ```
>
> The CLI and TUI seed an empty `{ "mcpServers": {} }` instead: they are non-interactive or list-driven, so sample entries would be noise rather than a starting point.
>
> Either way, seeding happens only when the file does not exist yet, and a read-only `--config` is never seeded at all.

> [!NOTE]
>
> `--config` is what you want when pointing the Inspector at a config file you
> didn't write: a coworker's, a client application's, or one checked into a
> repo. It guarantees the Inspector will not touch the file.

### Ad-hoc targets

Instead of a file you can name one server directly, either as a positional command (stdio) or a URL:

```bash theme={null}
mcp-inspector node build/index.js                              # stdio, positional
mcp-inspector --server-url https://api.example.com/mcp --transport http
```

### Shared server-selection flags

These flags are defined **separately by each of web, CLI, and TUI**. They are available in all three except where the **Divergence** column says otherwise:

| Flag | Meaning | Divergence |
| - | - | - |
| `--catalog <path>` | Writable catalog file. | None |
| `--config <path>` | Read-only session file. | None |
| `--server <name>` | Pick one named server out of the file. | **Selects only in the CLI.** The web client accepts it but ignores it with a note, listing every server. The TUI doesn't define it (an unknown-option error) and lets you choose interactively. |
| `--transport <type>` | `stdio`, `sse`, or `http`. | Ad-hoc targets only. |
| `--server-url <url>` | Server URL for SSE/HTTP. | Ad-hoc targets only. |
| `--cwd <path>` | Working directory for a stdio server process. | None |
| `-e <KEY=VALUE>` | Environment variables for a stdio server. Repeatable. | None |
| `--header "Name: Value"` | HTTP headers for an HTTP/SSE server. Repeatable. | Requires an ad-hoc HTTP/SSE server on the web client. |
| `--protocol-era <era>` | `legacy`, `auto`, or `modern`: the [protocol era](/docs/2026-07-28/tools/inspector/protocol-eras) to negotiate. | Requires an ad-hoc target on the web client. The CLI and TUI also let it override a file's `protocolEra`. |
| `--skill-catalog-max-skills <n>` / `--skill-catalog-max-bytes <n>` | Budget for a skills verification run (most skills, most bytes read). | **CLI and TUI only.** Overrides the file's `skillCatalogMaxSkills` / `skillCatalogMaxBytes`. |
| `[target...]` | Positional command/URL for one ad-hoc server. | None |
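
A minimal sketch of these flags on ad-hoc targets. The function names, the `./server` directory, the `LOG_FORMAT` and `REGION` variables, and the header value are hypothetical placeholders.

```bash theme={null}
# stdio target through the CLI; -e is repeated once per (hypothetical) variable.
inspect_local() {
  mcp-inspector --cli node build/index.js \
    --cwd ./server -e LOG_FORMAT=json -e REGION=eu \
    --method tools/list
}

# HTTP target through the web client, where --header and --protocol-era
# are accepted because the target is ad-hoc rather than read from a file.
inspect_remote() {
  mcp-inspector --server-url https://api.example.com/mcp --transport http \
    --header "X-Tenant: acme" --protocol-era modern
}
```

Quote each `--header` value so that the name and value reach the Inspector as one argument.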

### The `--` separator

The **web and TUI** clients pass everything after a bare `--` to the target command as its own arguments. This is how you pass a flag that the Inspector would otherwise eat:

```bash theme={null}
mcp-inspector node build/index.js -- --config /etc/myserver.conf --verbose
```

Without the separator, `--config` would be read as the Inspector's own read-only-session flag.

**The CLI splits the other way:** everything *before* `--` is the target, and everything after it is the Inspector's own options. Without a `--`, the CLI's target is only the leading run of arguments that don't start with a dash, so a server that takes flags needs the separator:

```bash theme={null}
mcp-inspector --cli node build/index.js --config /etc/myserver.conf --verbose -- --method tools/list
```
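
The CLI's split can be sketched as follows, which shows where a server flag lands with and without the separator. The function name and output format are hypothetical.

```bash theme={null}
# Hypothetical model of how the CLI divides target from options.
split_cli_args() (
  has_sep=no
  for arg in "$@"; do
    if [ "$arg" = "--" ]; then has_sep=yes; fi
  done
  target=""
  while [ "$#" -gt 0 ]; do
    case "$has_sep:$1" in
      yes:--) shift; break ;; # separator ends the target
      no:-*) break ;;         # no separator: first dash-prefixed argument ends it
    esac
    target="${target:+$target }$1"
    shift
  done
  printf 'target=[%s] options=[%s]\n' "$target" "$*"
)

split_cli_args node build/index.js --verbose -- --method tools/list
# target=[node build/index.js --verbose] options=[--method tools/list]
split_cli_args node build/index.js --verbose --method tools/list
# target=[node build/index.js] options=[--verbose --method tools/list]
```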

## Web-only flags

| Flag | Meaning |
| - | - |
| `--dev` | Run the Vite dev server instead of the pre-built bundle. Useful when working on the Inspector itself. |
| `--webhook-public-address <url>` | Public base URL at which MCP servers reach the [Events](/docs/2026-07-28/tools/inspector/web) webhook receiver, usually a tunnel you run. `/webhooks/events` is appended unless the value already ends in it. Takes precedence over `MCP_WEBHOOK_PUBLIC_ADDRESS`. |
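
A minimal sketch of how the receiver URL is derived from the flag, the environment variable, and the listener defaults. The function name and tunnel hostname are hypothetical, and URL validation is left out.

```bash theme={null}
# Hypothetical helper. $1 is the --webhook-public-address value, if any.
webhook_url() (
  fallback="http://${HOST:-127.0.0.1}:${CLIENT_PORT:-6274}"
  base=${1:-${MCP_WEBHOOK_PUBLIC_ADDRESS:-$fallback}} # flag, then env, then listener
  case "$base" in
    */webhooks/events) printf '%s\n' "$base" ;;
    *) printf '%s/webhooks/events\n' "$base" ;;
  esac
)

webhook_url https://tunnel.example.com  # https://tunnel.example.com/webhooks/events
```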

## CLI and TUI: OAuth client flags

These five are defined by the **CLI and TUI** only. The web client obtains the same settings through its Client Settings dialog.

| Flag | Environment variable | Meaning |
| - | - | - |
| `--client-config <path>` | `MCP_CLIENT_CONFIG_PATH` | Install-level client config. Default `~/.mcp-inspector/storage/client.json`. |
| `--client-id <id>` | None | OAuth client ID for a static client. Overrides `client.json`. |
| `--client-secret <secret>` | None | OAuth client secret for confidential clients. Overrides `client.json`. |
| `--client-metadata-url <url>` | None | CIMD metadata URL. Overrides `client.json`. |
| `--callback-url <url>` | `MCP_OAUTH_CALLBACK_URL` | The redirect URI sent to the authorization server. Default `http://127.0.0.1:6276/oauth/callback`. Must be a loopback host (`localhost`, `127.0.0.1` or any other `127.x.x.x` address, or `[::1]`): the local callback listener receives the authorization code over plaintext `http`, so any other host is rejected and there is no flag to override this. |
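
The loopback rule for `--callback-url` can be pre-checked in a script. This is a rough sketch with a hypothetical function name; it uses simple string matching rather than the Inspector's own URL parsing and does not range-check octets.

```bash theme={null}
# Hypothetical helper: succeeds when the URL's host is a loopback host.
is_loopback_callback() (
  rest=${1#*://}              # drop the scheme
  authority=${rest%%[/?#]*}   # drop path, query, and fragment
  authority=${authority##*@}  # drop any user info
  case "$authority" in
    "[::1]"|"[::1]:"*) exit 0 ;;
  esac
  host=${authority%%:*}       # drop the port
  if [ "$host" = localhost ]; then exit 0; fi
  printf '%s\n' "$host" | grep -Eq '^127(\.[0-9]{1,3}){3}$'
)

is_loopback_callback http://127.0.0.1:6276/oauth/callback && echo accepted
is_loopback_callback http://192.168.1.5:6276/oauth/callback || echo rejected
```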

## CLI-only flags

The whole scripting surface belongs to the CLI. See [CLI client](/docs/2026-07-28/tools/inspector/cli) for usage.

| Group | Flags |
| - | - |
| **What to invoke** | `--method`, `--tool-name`, `--tool-arg`, `--tool-args-json`, `--uri`, `--cursor`, `--prompt-name`, `--prompt-args`, `--event-name`, `--event-arg`, `--log-level`, `--metadata`, `--tool-metadata`, `--rename` |
| **How to run it** | `--connect-timeout`, `--format`, `-q` / `--quiet`, `--output`, `--output-format`, `--app-info`, `--advertise-apps`, `--strict`, `--verify`, `--require-digests`, `--completion <shell>` (`bash`, `zsh`, or `fish`) |
| **Load test** | `--load` and the `--load-*` flags that shape and judge a run, such as `--load-concurrency`, `--load-duration`, `--load-rate`, `--load-scenario` and `--load-max-p99` (see [Load testing](/docs/2026-07-28/tools/inspector/load-testing)) |
| **Auth** | `--use-stored-auth`, `--stored-auth-only`, `--relogin`, `--no-revoke`, `--wait-for-auth`, `--list-stored-auth`, `--print-handoff`, `--dpop`, `--oauth-debug` (see [Authorization](/docs/2026-07-28/tools/inspector/authorization)) |
| **Server Card** | `--server-card <url>`, `--card-var <key>=<value>` (see [Connecting from a card](/docs/2026-07-28/tools/inspector/cli#connecting-from-a-card)) |
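
A minimal sketch combining a server-selection flag with the invocation flags. The function name, file path, and server name are hypothetical, and the `tools/call` method value and `key=value` form of `--tool-arg` are assumptions to confirm against `mcp-inspector --cli --help`.

```bash theme={null}
# Hypothetical wrapper: call one tool on one named server from a read-only file.
# Assumption: --tool-arg takes key=value and tools/call is the method name.
call_tool() {
  mcp-inspector --cli --config ./mcp.json --server my-server \
    --method tools/call --tool-name "$1" --tool-arg "$2"
}
```

For example, `call_tool echo "message=hello world"` passes the quoted pair through as a single argument.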

## Environment variables

Environment variables split the same way as flags: two are read by the launcher itself, and the rest belong to the CLI and TUI, to the web backend, to Node.js, or to every client (the secret store).

### Read by the launcher

| Variable | Effect |
| - | - |
| `MCP_DEBUG` | Append the error stack to a top-level `--web` or `--tui` failure (a `--cli` failure always prints its [JSON error envelope](/docs/2026-07-28/tools/inspector/cli#exit-codes-and-error-envelopes) instead). Only when set to a meaningful value: `0`, `false`, and empty read as off. |
| `DEBUG` | Same, with the same meaningful-value rule, so a stray `DEBUG=0` doesn't turn stack traces on and `DEBUG` still works as the npm `debug` package's namespace filter. |

The TUI reads both variables itself, with the same rule, for its own top-level failure.
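
The meaningful-value rule can be sketched as below. The function names are hypothetical.

```bash theme={null}
# Hypothetical helper: empty, 0, and false read as off.
is_meaningful() {
  case "$1" in
    ""|0|false) return 1 ;;
    *) return 0 ;;
  esac
}

# Hypothetical helper: would a failure in this mode get a stack appended?
wants_stack() {
  if [ "$1" = cli ]; then return 1; fi # the CLI prints its JSON envelope instead
  is_meaningful "${MCP_DEBUG:-}" || is_meaningful "${DEBUG:-}"
}

(MCP_DEBUG="" DEBUG=0; wants_stack web || echo "no stack")  # no stack
```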

### CLI and TUI

Some of these are read by the web backend or by `mcpdo` too, as the **Read by** column shows.

| Variable | Read by | Effect |
| - | - | - |
| `MCP_CATALOG_PATH` | Web, CLI, TUI, mcpdo | Fallback for `--catalog`. Every client ignores it when `--config` is given. The CLI honors it only when no ad-hoc target is given, so a shell that exports it can still run one-off ad-hoc invocations. The web client and TUI apply it regardless, so combining it with an ad-hoc target is rejected there. |
| `MCP_CLIENT_CONFIG_PATH` | CLI, TUI, mcpdo | Fallback for `--client-config`. |
| `MCP_OAUTH_CALLBACK_URL` | CLI, TUI, mcpdo | Fallback for `--callback-url`. |
| `MCP_STORAGE_DIR` | Web, CLI, TUI, mcpdo | Storage directory. Relocates the OAuth state file (`<dir>/oauth.json`) and the secrets file (`<dir>/secrets.json`). |
| `MCP_INSPECTOR_OAUTH_STATE_PATH` | CLI, TUI, mcpdo | Per-file override of the OAuth state path. Takes precedence over `MCP_STORAGE_DIR`. |
| `MCP_AUTO_OPEN_ENABLED` | Web, CLI, mcpdo | Controls browser auto-open. `false` never opens one. In the CLI, `true` forces auto-open and lets interactive OAuth run without a TTY, and unset opens only on a TTY. In the web client, unset opens the UI at launch. The TUI does not read it. |
| `MCP_INSPECTOR_LOG_DIR` | TUI | Directory of the TUI's `auth.log`. Defaults to `~/.mcp-inspector`. |
| `LOG_LEVEL` | TUI | Level of that log, as a pino level name. Defaults to `info`. |
| `NO_COLOR` | CLI, mcpdo | Any non-empty value disables ANSI styling in human-readable output: all of mcpdo's `--format text` output (the same as `--plain`), and the sign-in prompt the CLI writes to stderr. |
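
`MCP_CATALOG_PATH` has the most client-specific behavior in this table. A sketch of the decision for web, CLI, and TUI, assuming no `--catalog` flag was passed (the function name and output words are hypothetical):

```bash theme={null}
# Hypothetical helper. Arguments: client, --config value, ad-hoc target ("" if absent).
catalog_env_outcome() (
  client=$1 config=$2 target=$3
  if [ -z "${MCP_CATALOG_PATH:-}" ] || [ -n "$config" ]; then
    echo ignored  # unset, or --config was given
  elif [ -z "$target" ]; then
    echo used
  elif [ "$client" = cli ]; then
    echo ignored  # the CLI lets the ad-hoc target win
  else
    echo rejected # web and TUI see a catalog plus an ad-hoc target
  fi
)

(MCP_CATALOG_PATH=/tmp/mcp.json; catalog_env_outcome web "" "node build/index.js")  # rejected
```

If your shell exports the variable, `env -u MCP_CATALOG_PATH mcp-inspector node build/index.js` clears it for a single web run.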

### Web backend environment variables

| Variable | Effect |
| - | - |
| `MCP_INSPECTOR_API_TOKEN` | Pin the [session token](/docs/2026-07-28/tools/inspector/web#the-session-token) instead of generating a random one per launch. |
| `DANGEROUSLY_OMIT_AUTH` | Disable the `/api/*` token check entirely. Only the values `true` and `1` disable the check. |
| `HOST` | Bind host. Defaults to `127.0.0.1`. |
| `CLIENT_PORT` | Web UI port. Defaults to `6274`. |
| `DANGEROUSLY_BIND_ALL_INTERFACES` | Required opt-in to bind a wildcard host (`0.0.0.0`, `::`, or any equivalent spelling). |
| `ALLOWED_ORIGINS` | Comma-separated origin allow-list. **Replaces** the default list rather than merging. |
| `MCP_INSPECTOR_ALLOWED_HOSTS` | Comma-separated extra hostnames accepted in the `Host` header, for a reverse proxy that rewrites `Host`. `localhost` and `*.localhost`, IPv4 and bracketed IPv6 literals, the bind host (unless it is a wildcard), and the hostname of every `ALLOWED_ORIGINS` entry are always accepted. An entry starting with `.` (`.example.com`) admits that domain and its subdomains. An entry with a scheme, port, path, wildcard, or whitespace is dropped with a warning. The port is not compared. Any other `Host` gets a `403`. |
| `MCP_PROXY_AUTH_TOKEN` | Deprecated v1 name for `MCP_INSPECTOR_API_TOKEN`, used only when the new name is unset. |
| `MCP_SANDBOX_PORT` | MCP Apps sandbox port. Defaults to `6275`; `0` asks the OS for a free port. |
| `SERVER_PORT` | v1's proxy port, now only a fallback for the sandbox port when `MCP_SANDBOX_PORT` is unset or invalid. |
| `MCP_APP_ORIGIN_PORT` | Port of the app-origin server used by MCP Apps that declare `_meta.ui.domain`. Defaults to `6278`; `0` asks the OS. |
| `MCP_SANDBOX_FULL_ADDRESS` | Public URL of the MCP Apps sandbox proxy, for running behind a reverse proxy. |
| `MCP_APP_ORIGIN_FULL_ADDRESS` | Public origin that `_meta.ui.domain` app documents are served from, for running behind a reverse proxy. |
| `MCP_WEBHOOK_PUBLIC_ADDRESS` | Public base URL of the Events webhook receiver, which is a `POST /webhooks/events` route on the UI listener. Defaults to `http://<bind host>:<CLIENT_PORT>/webhooks/events`, which a remote server usually cannot reach, so point it at a tunnel or reverse proxy you run. `/webhooks/events` is appended unless the value already ends in it. A value that is not an absolute `http(s)` URL, or carries credentials, a query string or a fragment, is ignored with a warning. `--webhook-public-address` wins over it, and **Client Settings → Webhook receiver** can change it for the life of the process. |
| `MCP_LOG_FILE` | Append the backend's structured (JSON lines) log to this file. |
| `INSPECTOR_TLS_KEY_PATH` | PEM private key for the web UI listener. Set together with `INSPECTOR_TLS_CERT_PATH` to serve the UI over `https`. Setting one without the other, an unreadable file, or a key and certificate that are not a usable pair is a startup error. The listener does not fall back to `http`. A blank value counts as unset. Only the UI listener is covered. The sandbox and app-origin listeners stay `http`. The CLI's `--print-handoff` emits an `https://` deep link when both are set. |
| `INSPECTOR_TLS_CERT_PATH` | PEM certificate (or chain) for the key in `INSPECTOR_TLS_KEY_PATH`. |
| `MCP_AUTO_OPEN_ENABLED` | `false` stops the browser from opening at launch. See [CLI and TUI](#cli-and-tui). |
| `MCP_CATALOG_PATH`, `MCP_STORAGE_DIR` | As described under [CLI and TUI](#cli-and-tui). |
| `HTTPS_PROXY` / `HTTP_PROXY` / `NO_PROXY` | Standard proxy routing for outbound MCP connections. |
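
The `MCP_INSPECTOR_ALLOWED_HOSTS` matching can be sketched as follows. The function name is hypothetical, and the sketch is partial: it omits the bind host, the `ALLOWED_ORIGINS` hostnames, entry validation, and strict IP-literal parsing.

```bash theme={null}
# Hypothetical, partial model of the Host header check. $1 is the Host value.
host_verdict() (
  case "$1" in
    "["*"]"|"["*"]:"*) echo allow; exit 0 ;; # bracketed IPv6 literal
  esac
  host=${1%%:*}                              # the port is not compared
  case "$host" in
    localhost|*.localhost) echo allow; exit 0 ;;
  esac
  if printf '%s\n' "$host" | grep -Eq '^[0-9]{1,3}(\.[0-9]{1,3}){3}$'; then
    echo allow; exit 0                       # IPv4 literal
  fi
  set -f; IFS=,                              # split on commas, no globbing
  for entry in ${MCP_INSPECTOR_ALLOWED_HOSTS:-}; do
    case "$entry" in
      .*) case ".$host" in *"$entry") echo allow; exit 0 ;; esac ;; # domain and subdomains
      "$host") echo allow; exit 0 ;;                                # exact hostname
    esac
  done
  echo 403
)

(MCP_INSPECTOR_ALLOWED_HOSTS=.example.com; host_verdict api.example.com:8443)  # allow
(MCP_INSPECTOR_ALLOWED_HOSTS=.example.com; host_verdict badexample.com)        # 403
```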

> [!WARNING]
>
> Never combine `DANGEROUSLY_OMIT_AUTH` and `DANGEROUSLY_BIND_ALL_INTERFACES`.
> The web backend spawns processes and holds OAuth tokens, so anyone who can
> reach it can drive it.

What the token does and does not protect is laid out under [The web backend and its API token](/docs/2026-07-28/tools/inspector/security#the-web-backend-and-its-api-token).
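
One way to enforce the warning above in a shared launch script is a guard like this sketch. The function name is hypothetical, and it is deliberately stricter than the Inspector: it treats any non-empty value as set.

```bash theme={null}
# Hypothetical wrapper: refuse to start the web client with both opt-outs set.
safe_web_launch() (
  if [ -n "${DANGEROUSLY_OMIT_AUTH:-}" ] && [ -n "${DANGEROUSLY_BIND_ALL_INTERFACES:-}" ]; then
    echo "refusing to start: no auth on a wildcard bind" >&2
    exit 1
  fi
  mcp-inspector --web "$@"
)
```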

### Node.js variables

These belong to Node, not the Inspector, but they solve a common connection problem: a server with a self-signed or privately issued certificate (`https://localhost`, say) fails to connect with a generic fetch error. Every client connects from Node, the web client included (from its backend, not the browser), so trusting the certificate in your browser does not help.

| Variable | Effect |
| - | - |
| `NODE_EXTRA_CA_CERTS` | PEM file of extra CA certificates (or the self-signed certificate itself) to trust in addition to Node's bundled ones. Read once at startup. **Prefer this.** |
| `NODE_TLS_REJECT_UNAUTHORIZED` | `0` disables certificate verification for **every** TLS connection the process makes, OAuth servers included. Local development only. |
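
A minimal sketch of the preferred route, scoping the extra certificate to one run. The function name, certificate path, and URL are hypothetical.

```bash theme={null}
# Hypothetical wrapper. $1: PEM file to trust, $2: server URL.
inspect_private_tls() {
  if [ ! -r "$1" ]; then
    echo "cannot read CA file: $1" >&2
    return 1
  fi
  # Set at launch, because Node reads the variable once at startup.
  NODE_EXTRA_CA_CERTS="$1" mcp-inspector --cli \
    --server-url "$2" --transport http --method tools/list
}
```

For example: `inspect_private_tls ./dev-ca.pem https://localhost:8443/mcp`. Certificate verification stays on for every connection.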

### Secret store variables

Read by **every** client: web, CLI, TUI, and [mcpdo](/docs/2026-07-28/tools/inspector/mcpdo). How they combine is described under [Where secrets are stored](#where-secrets-are-stored).

| Variable | Effect |
| - | - |
| `MCP_INSPECTOR_SECRET_STORE` | `keyring`, `file`, or `memory` (case-insensitive) picks the store outright and skips the keychain probe. Empty counts as unset; any other value is ignored with a warning. |
| `MCP_INSPECTOR_SECRET_FILE` | Path of the file store. Defaults to `secrets.json` in `MCP_STORAGE_DIR` when that is set, else `~/.mcp-inspector/secrets.json`. |
| `MCP_INSPECTOR_SECRET_KEY_FILE` | Path of a file holding the passphrase that encrypts the file store (trailing line breaks removed). **Preferred**, and what Docker and Compose secrets are for. If the file is missing, unreadable or empty, the store refuses to read or write. |
| `MCP_INSPECTOR_SECRET_KEY` | The passphrase itself. Use a generated, high-entropy value. Setting both key variables (with a non-blank `MCP_INSPECTOR_SECRET_KEY`) is an error. |
| `MCP_INSPECTOR_PERSIST_TOKENS` | Which acquired OAuth tokens are persisted: `all` (default), `access` (no refresh tokens), or `none` (re-authorize every run). Client secrets are always persisted. |
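
The interaction between the two key variables can be sketched as below. The function name and output words are hypothetical. It reports where the key would come from and never prints the key.

```bash theme={null}
# Hypothetical helper: prints file, env, or none; fails on a bad setup.
secret_key_source() (
  file=${MCP_INSPECTOR_SECRET_KEY_FILE:-}
  key=${MCP_INSPECTOR_SECRET_KEY:-}
  # Only an unset key file variable skips the file; set to an empty value, it fails below.
  if [ -z "${MCP_INSPECTOR_SECRET_KEY_FILE+set}" ]; then
    if [ -n "$key" ]; then echo env; else echo none; fi
    exit 0
  fi
  if [ -n "$key" ]; then
    echo "both key variables are set" >&2
    exit 1
  fi
  # Command substitution drops trailing newlines; a failed read yields "".
  value=$(cat "$file" 2>/dev/null || true)
  if [ -z "$value" ]; then
    echo "key file is missing, unreadable, or empty" >&2
    exit 1
  fi
  echo file
)
```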

## Where secrets are stored

The Inspector keeps credentials out of `mcp.json`, `client.json` and `oauth.json`, so that sharing, committing or syncing those files does not leak them. These are stored in a **secret store** instead:

* acquired OAuth tokens (access, refresh and IdP session tokens);
* each server's OAuth client secret, and the enterprise IdP client secret from Client Settings;
* each stdio server's `env:` values. When an entry is saved, each `env` key stays in `mcp.json` with an empty value and the real value goes to the store.

**`headers` are not moved.** They are saved in `mcp.json` exactly as written, so a header that carries a credential stays in the file.
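
One way to keep such a credential out of the file, sketched here for the CLI, is to supply it per run with `--header` on top of a read-only `--config`. The function name, `API_TOKEN`, the file path, and the server name are hypothetical.

```bash theme={null}
# Hypothetical wrapper: the token comes from the environment, and --config
# is never written, so the header is not saved to the file.
list_tools_with_token() {
  mcp-inspector --cli --config ./mcp.json --server my-server \
    --header "Authorization: Bearer ${API_TOKEN:?set API_TOKEN first}" \
    --method tools/list
}
```

The trade-off is that command-line arguments can be visible to other local users through the process list while the command runs.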

### How the store is chosen

Each process picks one store, once, the first time it needs it: the web backend at startup, the CLI and TUI on first use. All clients use the same order:

1. **`MCP_INSPECTOR_SECRET_STORE`**, if set to `keyring`, `file` or `memory`. Nothing is probed.
2. **The OS keychain**, if a probe reaches it: Keychain on macOS, Credential Manager on Windows, the Secret Service (libsecret, such as GNOME Keyring or KWallet) on Linux. Entries go under the service name `mcp-inspector`. Most desktop installs stop here.
3. **A fallback**, announced on stderr:
   * `memory` in a container whose secrets directory is **not** on a mounted volume, because a file in the container's writable layer would be lost anyway;
   * `file` everywhere else.

| Where you run it | Store | Survives a restart? |
| - | - | - |
| Desktop macOS or Windows, or Linux with a Secret Service running | OS keychain | Yes |
| Linux without libsecret or a Secret Service | File (`secrets.json`, mode `0600`) | Yes |
| Headless server or SSH session with no D-Bus session | File | Yes |
| Android/Termux | File | Yes |
| Container with **no volume** on the secrets directory | Memory | No, this session only |
| Container **with** a volume on the secrets directory | File | Yes |

> [!WARNING]
>
> **With no keychain, secrets go to a plaintext file without your asking for it.** On a host where the keychain probe fails (Linux without libsecret or a running Secret Service, a headless server or SSH session with no D-Bus session, Android/Termux), the Inspector **automatically** stores secrets in a file, `~/.mcp-inspector/secrets.json` by default. Unless you supply a key, that file is **unencrypted**. Mode `0600` keeps out other non-root users, but not root, not backups or copies of your home directory, and not any program running as you, including the stdio servers the Inspector starts.
>
> Pick one:
>
> * **Get a keychain back:** install libsecret and run a Secret Service (for example `gnome-keyring`), or run the Inspector inside a desktop session. On the next start the Inspector moves the file's secrets into the keychain and deletes the file.
> * **Encrypt the file:** supply a generated key with `MCP_INSPECTOR_SECRET_KEY_FILE` (preferred) or `MCP_INSPECTOR_SECRET_KEY`.
> * **Don't write secrets to disk at all:** `MCP_INSPECTOR_SECRET_STORE=memory`, and re-enter them each session.
>
> Even encrypted, secrets on disk carry moderate risk. See [what the file store protects against](/docs/2026-07-28/tools/inspector/security#what-the-file-store-protects-against).

[mcpdo](/docs/2026-07-28/tools/inspector/mcpdo) never falls back to `memory`: its commands and its daemon are separate processes, so it uses the file store instead.
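
The selection order, including the mcpdo exception, can be sketched as a function. The name and the `yes`/`no` arguments are hypothetical stand-ins for the real probes.

```bash theme={null}
# Hypothetical model. Arguments: client, keychain reachable, in a container,
# secrets directory on a mounted volume (the last three are yes or no).
choose_store() (
  client=$1 keychain=$2 container=$3 volume=$4
  forced=$(printf '%s' "${MCP_INSPECTOR_SECRET_STORE:-}" | tr '[:upper:]' '[:lower:]')
  case "$forced" in
    keyring|file|memory) echo "$forced"; exit 0 ;; # explicit choice, no probe
    "") ;;                                         # empty counts as unset
    *) echo "ignoring unknown store: $forced" >&2 ;;
  esac
  if [ "$keychain" = yes ]; then
    echo keyring
  elif [ "$container" = yes ] && [ "$volume" = no ] && [ "$client" != mcpdo ]; then
    echo memory
  else
    echo file
  fi
)

(unset MCP_INSPECTOR_SECRET_STORE; choose_store web no yes no)    # memory
(unset MCP_INSPECTOR_SECRET_STORE; choose_store mcpdo no yes no)  # file
```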

### The file store

The file lives at `MCP_INSPECTOR_SECRET_FILE` if set, else `secrets.json` inside `MCP_STORAGE_DIR` if that is set, else `~/.mcp-inspector/secrets.json`. The default sits **beside** the storage directory (`~/.mcp-inspector/storage`), not inside it.
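
A minimal sketch of that lookup order, handy when a backup script needs to exclude the file. The function name is hypothetical.

```bash theme={null}
# Hypothetical helper: print the path the file store would use.
secrets_file() {
  if [ -n "${MCP_INSPECTOR_SECRET_FILE:-}" ]; then
    printf '%s\n' "$MCP_INSPECTOR_SECRET_FILE"
  elif [ -n "${MCP_STORAGE_DIR:-}" ]; then
    printf '%s/secrets.json\n' "$MCP_STORAGE_DIR"
  else
    printf '%s/.mcp-inspector/secrets.json\n' "$HOME" # beside storage/, not inside it
  fi
}
```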

* **Encryption is opt-in.** With a key, the file is encrypted with AES-256-GCM, and the passphrase is stretched by scrypt with a random salt regenerated on every write. Generate the key rather than choosing it, for example `(umask 077 && mkdir -p ~/.config/mcp-inspector && openssl rand -base64 32 > ~/.config/mcp-inspector/secret-key)`, and keep it away from the secrets file, its backups and any repository.
* **Adding a key later is safe.** The next write upgrades a plaintext file in place.
* **Changing or losing the key is not.** A file that no longer decrypts reads as empty, and the Inspector refuses to overwrite it. Restore the key, or delete the file and enter the values again.
* **Permissions are enforced.** The file is written `0600` and re-tightened at startup. If it can't be (another owner, a read-only mount), the log and the settings footer say so.
* **Concurrent Inspectors are safe.** A CLI run next to a web session serializes on a lock beside the file and verifies each write by reading it back.

### Where the active store is reported

* **On stderr**, when the store is selected: a warning on any keychain fallback, and another if the file is unencrypted, loosely permissioned or unreadable. Both end with a link to the Inspector's [secret storage guide](https://github.com/modelcontextprotocol/inspector/blob/main/docs/secret-storage.md). The web client's startup banner has a `Secrets:` line on every run.
* **In the web client**, a footer in the **Client Settings**, **Server Settings** and **Add / Edit / Clone server** dialogs names the store, and turns into a warning when it is memory-only, unencrypted, loosely permissioned or unreadable.

### Moving back to a keychain

Install libsecret (or start a Secret Service) on a machine that was using the file store, and the next start selects the keychain and **moves the file's contents into it**. A value already in the keychain wins over the file's. The file is deleted only once every entry is accounted for, and a file that can't be decrypted is left in place. Setting `MCP_INSPECTOR_SECRET_STORE=keyring` triggers the same hand-off. Choosing `file` or `memory` never copies anything out of the keychain.

## Catalog file format

A catalog or config file uses the familiar MCP client config shape (an `mcpServers` object) with per-server Inspector settings alongside:

```json theme={null}
{
  "mcpServers": {
    "my-stdio-server": {
      "command": "node",
      "args": ["build/index.js"],
      "env": { "API_KEY": "..." }
    },
    "my-modern-server": {
      "type": "http",
      "url": "https://api.example.com/mcp",
      "protocolEra": "modern",
      "modernLogLevel": "info",
      "headers": { "X-Tenant": "acme" },
      "roots": [{ "uri": "file:///Users/me/project", "name": "project" }]
    }
  }
}
```

Fields that equal their default are omitted when the Inspector writes the file back, keeping diffs minimal. `protocolEra` (see [Protocol eras](/docs/2026-07-28/tools/inspector/protocol-eras)) defaults to `legacy` and `modernLogLevel` to `debug`. `"type": "http"` is accepted as an alias of `"streamable-http"` and written back in the long form.

The Inspector-specific fields and their defaults:

| Field | Default | Meaning |
| - | - | - |
| `headers` | | HTTP headers for an SSE or Streamable HTTP server, as a flat object. |
| `metadata` | | Default `_meta` object merged into every outgoing request. Values may be any JSON. |
| `protocolEra` | `legacy` | `legacy`, `auto`, or `modern`. See [Protocol eras](/docs/2026-07-28/tools/inspector/protocol-eras). |
| `elicitCapability` | `both` | Elicitation capability advertised to the server: `off`, `url`, `form`, or `both`. Read by `mcpdo` only. |
| `modernLogLevel` | `debug` | Per-request log level stamped on modern connections, or `off`. Legacy connections ignore it. |
| `connectionTimeout` | `30000` | Connect-time timeout in ms. `0` disables it. Values above `2147483647` (the longest a timer can wait) are clamped to it. |
| `requestTimeout` | | Per-request timeout in ms. |
| `taskTtl` | `60000` | TTL in ms for tasks created with **Run as task**. |
| `autoRefreshOnListChanged` | `false` | Refresh the tools, resources, and prompts lists on `list_changed` instead of only flagging the indicator. |
| `paginatedLists` | `false` | Fetch the lists one page at a time instead of aggregating every page on load. Web only: the TUI always loads every list in full. |
| `suppressNotificationStream` | `false` | Legacy-era Streamable HTTP only: do not open the standalone `GET` notification stream. |
| `cookieJar` | `false` | Streamable HTTP and SSE: keep an in-memory cookie jar for the connection, for a server behind a load balancer that routes by cookie affinity. Cookies last one connection, are never written to disk, and are never sent to another origin. |
| `serverCard` | | An imported server's [Server Card](/docs/2026-07-28/tools/inspector/web#server-cards) source: `{ "kind": "url", "cardUrl" }`, or `{ "kind": "inline", "catalogUrl", "identifier" }` for a card inline in a catalog. The card isn't stored. |
| `advertisedExtensions` | | Per-extension overrides of which extensions the Inspector advertises, keyed by extension id. |
| `maxFetchRequests` | `1000` | HTTP requests kept in the Network log for this server. `0` means unlimited. |
| `skillCatalogMaxSkills` | `256` | Most skills read in one skills verification run. A positive integer. |
| `skillCatalogMaxBytes` | `67108864` | Most bytes read across all skills in one skills verification run (64 MiB). A positive integer. |
| `roots` | | Roots advertised through the `roots` capability, each `{ "uri", "name" }`. |
| `oauth.clientId` | | OAuth client ID for a static client. |
| `oauth.clientSecret` | | OAuth client secret for a confidential client. Kept in the secret store, not in the file. |
| `oauth.clientPrivateKey` | | Enterprise-managed only: a PKCS#8 PEM or private JWK used for `private_key_jwt` client authentication at the resource authorization server. Kept in the secret store. |
| `oauth.expectedIssuer` | | Enterprise-managed only: pins the resource authorization server the client credentials belong to. |
| `oauth.scopes` | | Scopes to request, as one string. |
| `oauth.enterpriseManaged` | | `true` connects through the enterprise IdP (EMA) instead of standard OAuth. |
| `oauth.onInsufficientScope` | `reauthorize` | Step-up policy for `403 insufficient_scope`: `reauthorize` or `throw`. |
| `oauth.dpop` | `false` | Request [DPoP](/docs/2026-07-28/tools/inspector/authorization#dpop-sender-constrained-tokens)-bound tokens. Only `true` is written. |
| `oauth.skipIssuerMetadataValidation` | `false` | Accept authorization-server metadata whose `issuer` does not match its URL. Weakens a security check; see [Issuer checks](/docs/2026-07-28/tools/inspector/authorization#issuer-checks). Only `true` is written. |
| `oauth.requestRefreshToken` | `true` | Whether the client declares the `refresh_token` grant when it registers. Only `false` is written. |
| `oauth.scopeOnRefresh` | `false` | Whether a refresh-token request carries `scope`. Only `true` is written. |
| `oauth.revokeOnClear` | `true` | Whether clearing this server's OAuth state also revokes the grant at the authorization server (RFC 7009). Only `false` is written. |
| `oauth.authorizationParams` | | Extra query parameters for the authorization request. Reserved keys are dropped with a warning. |
| `oauth.authorizationUrl` | | Overrides the `authorization_endpoint` the authorization server's metadata advertises. |
| `oauth.tokenUrl` | | Overrides the `token_endpoint` the authorization server's metadata advertises. |
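
A sketch of an entry that overrides a few of these defaults. The function name, server name, client ID, and timeout values are hypothetical. The dotted `oauth.*` names go in the server's `oauth` block.

```bash theme={null}
# Hypothetical helper: write an example file to the path in $1.
write_example_config() {
  cat > "$1" <<'JSON'
{
  "mcpServers": {
    "tuned-server": {
      "type": "streamable-http",
      "url": "https://api.example.com/mcp",
      "connectionTimeout": 10000,
      "requestTimeout": 60000,
      "cookieJar": true,
      "oauth": {
        "clientId": "example-client",
        "revokeOnClear": false
      }
    }
  }
}
JSON
}
```

The entry leaves out `oauth.clientSecret`, which belongs in the secret store rather than in the file.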

You do not have to hand-write these files. The web client can [import an existing client config](/docs/2026-07-28/tools/inspector/recipes#importing-an-existing-client-config) (from Claude Desktop, Cursor, Cline, or VS Code) or a registry `server.json`, and it can [import a server from its Server Card](/docs/2026-07-28/tools/inspector/web#importing-from-a-card).