# Load testing
Source: https://modelcontextprotocol.io/docs/2026-07-28/tools/inspector/load-testing

Call a tool, or a weighted mix of tools, resources and prompts, repeatedly and concurrently from the web client, the CLI or mcpdo, then read the latency and error-rate summary.

The Inspector can aim one of its own connections at a server and keep calling it, so you can see how the server behaves under concurrent or sustained traffic without rebuilding the connection's transport, headers and OAuth in a separate script. When the run ends, you get one latency and error-rate summary.

One engine runs behind three front ends, so the settings, their defaults and the summary fields mean the same thing in each:

| Client | How to start a run |
| - | - |
| [Web](/docs/2026-07-28/tools/inspector/web) | The **Load test** button on a tool, on the Tools screen. |
| [CLI](/docs/2026-07-28/tools/inspector/cli) | `--method tools/call --load`, which connects, runs and disconnects. |
| [mcpdo](/docs/2026-07-28/tools/inspector/mcpdo) | `tools/call --load` against an open connection, run inside the daemon. |

## In the web client

Select a tool on the Tools screen and choose **Load test**, beside **Execute Tool**. Each call sends the arguments currently in the tool's form, so fill those in first. Placeholders such as `{{seq}}` in a value are filled in per call (see [Varying the arguments](#varying-the-arguments)).

![](https://mintcdn.com/mcp/wLu3KAa2YGoA7yJe/images/inspector/load-test-button.png?fit=max\&auto=format\&n=wLu3KAa2YGoA7yJe\&q=85\&s=f5a43de3b4e2fe091e6c5a0491929731)

The **Load test** button beside **Execute Tool**. This form's message, `load {{seq}}`, gives each call a distinct value.

The panel load-tests either the selected tool or a pasted [scenario](#scenarios). Set the concurrency, the rate (leave it empty to run as fast as possible), the duration or request count, and a warm-up. Alternatively, enter comma-separated **Steps** to run [stepped load](#stepped-and-ramped-load) by concurrency or by rate. Then choose **Start**.

![](https://mintcdn.com/mcp/wLu3KAa2YGoA7yJe/images/inspector/load-test-form.png?fit=max\&auto=format\&n=wLu3KAa2YGoA7yJe\&q=85\&s=bd6b4d040987eec16588bdd6cb95e771)

The form, set for 10 calls in flight at 40 calls per second for 6 seconds, after a 1-second warm-up.

While the run is in progress, a progress line shows the calls so far and the latest p50 and p99. **Stop** ends the run early.

![](https://mintcdn.com/mcp/wLu3KAa2YGoA7yJe/images/inspector/load-test-running.png?fit=max\&auto=format\&n=wLu3KAa2YGoA7yJe\&q=85\&s=f078cfcc490ade4db845207d3bcdaf3a)

A run in progress.

When the run ends, the summary renders as tables: an overview of counts and rates, the latency percentiles of the successful and failed calls, and the warm-up, steps, stages and error messages when the run has them. The fields are the same ones the command line reports, described in [The summary](#the-summary).

![](https://mintcdn.com/mcp/wLu3KAa2YGoA7yJe/images/inspector/load-test-summary.png?fit=max\&auto=format\&n=wLu3KAa2YGoA7yJe\&q=85\&s=1493229de8e0ae2ae06e87726f18bc33)

The summary of that run: every call succeeded, and the target rate of 40 calls per second was met with no dropped slots.

![](https://mintcdn.com/mcp/wLu3KAa2YGoA7yJe/images/inspector/load-test-scenario-stages.png?fit=max\&auto=format\&n=wLu3KAa2YGoA7yJe\&q=85\&s=2e7be20ec8319f423ef95c3b4fbd53ce)

A two-step scenario run at concurrency 2, 4 and 8. The `get_temp` step omits a required argument, so every one of its calls fails, and the summary shows the per-step rows, the per-stage rows and the error tally.

The run happens in the browser rather than on the backend, because the connection being inspected (its transport, OAuth tokens, headers and negotiated era) lives in the tab. Every call therefore crosses the browser-to-backend hop, and the page records each call in the monitoring sidebar, so latencies include both costs. Close the sidebar for figures that measure the server rather than the page.

## From the command line

To start a run from the CLI or from mcpdo, add `--load` to a tool call:

```bash theme={null}
# 20 calls in flight for 30 seconds
mcp-inspector --cli <server> --method tools/call --tool-name search \
  --tool-arg query=mcp --load --load-concurrency 20 --load-duration 30

# exactly 500 calls, started at no more than 50 per second
mcp-inspector --cli <server> --method tools/call --tool-name search \
  --tool-arg query=mcp --load --load-requests 500 --load-rate 50

# the first run again, on an open mcpdo connection
mcpdo @my-server tools/call search query:=mcp --load --load-concurrency 20 --load-duration 30
```

| Flag | Meaning |
| - | - |
| `--load` | Load-test the tool instead of calling it once. Requires `--method tools/call` and `--tool-name <name>` (or a [scenario](#scenarios)). |
| `--load-concurrency <n>` | The most calls in flight at once (default `10`). |
| `--load-duration <sec>` | Stop *starting* calls after this many seconds. Calls already in flight still finish. Default `10` when `--load-requests` is not set. |
| `--load-requests <n>` | Stop after starting this many calls. With `--load-duration` too, whichever is reached first ends the run. |
| `--load-rate <n>` | Start at most this many calls per second across all workers, spaced evenly (default unlimited). |
| `--load-progress <sec>` | How often to print a progress line on stderr (default `5`). See [Watching a run](#watching-a-run). |
| `--load-interval <sec>` | Also report the run as a time series of buckets this long. |
| `--load-warmup <sec>` | Run this long first, at the same concurrency and rate, and leave those calls out of every figure. |

The other `--load-*` flags shape the traffic or judge the result, and each group is covered below:

| Topic | Flags |
| - | - |
| [Varying the arguments](#varying-the-arguments) | `--load-args-file`, `--load-args-random`, and placeholders in argument values |
| [Scenarios](#scenarios) | `--load-scenario` |
| [Stepped and ramped load](#stepped-and-ramped-load) | `--load-steps`, `--load-ramp`, `--load-step-by`, `--load-step-duration`, `--load-stop-on-breach` |
| [Open loop](#open-loop) | `--load-open-loop` |
| [Saving every call](#saving-every-call) | `--output` (CLI only) |
| [Thresholds](#thresholds) | `--load-max-error-rate`, `--load-max-p50`, `--load-max-p95`, `--load-max-p99`, `--load-min-throughput` |
| [Comparing against a baseline](#comparing-against-a-baseline) | `--load-baseline`, `--load-max-regression` |
| [Multiple sessions](#multiple-sessions) | `--load-connections` |
| [Session churn](#session-churn) | `--load-churn`, `--load-churn-calls` |
| [Notification fan-out](#notification-fan-out) | `--load-subscribe`, `--load-subscribers`, `--load-subscribe-wait` |
| [Multiple generator processes](#multiple-generator-processes) | `--load-workers` (CLI only) |

Each `--load-*` flag requires `--load`. In the CLI, `--load` is rejected with any method other than `tools/call`, and with `--app-info`, `--output-format`, `--list-stored-auth` and `--print-handoff`. Each of those mistakes, and each pair of `--load-*` flags that cannot be combined, exits `1` with the envelope `code` `load_flag_conflict`.

## The summary

The [web client](#in-the-web-client) shows the summary as tables. On the command line it goes to stdout in one of three shapes:

* **`--format text`, or no `--format` when stdout is a terminal:** a short, readable table, in colour unless `NO_COLOR` is set. mcpdo prints the same one.
* **`--format json`:** the summary wrapped in `{ "result": … }`.
* **No `--format` when stdout is a pipe or a file:** the bare summary as pretty-printed JSON, so scripts written against earlier releases keep working. Pass `--format json` to be explicit.

The JSON summary looks like this:

```json theme={null}
{
  "tool": "search",
  "concurrency": 20,
  "durationMs": 30000,
  "requests": 41210,
  "ok": 41187,
  "toolErrors": 0,
  "errors": 23,
  "errorRate": 0.0006,
  "elapsedMs": 30012.4,
  "throughput": 1373.12,
  "okThroughput": 1372.35,
  "latencyMs": {
    "min": 2.1,
    "mean": 14.5,
    "p50": 12.9,
    "p90": 22.4,
    "p95": 30.7,
    "p99": 61.3,
    "p999": 140.2,
    "max": 212.8
  },
  "errorLatencyMs": {
    "min": 30001.2,
    "mean": 30003.1,
    "p50": 30002.9,
    "p90": 30004.1,
    "p95": 30004.6,
    "p99": 30004.8,
    "p999": 30004.8,
    "max": 30004.8
  },
  "errorMessages": [{ "message": "Request timed out", "count": 23 }],
  "toolErrorMessages": []
}
```

* **`toolErrors`** counts results that carry `isError: true`, meaning the tool ran and reported a failure. **`errors`** counts calls that never produced a result, such as protocol errors, request timeouts or a dropped connection. `errorRate` is both together over `requests`, rounded to four places.
* **`errorMessages`** groups the thrown messages by frequency. It keeps the first ten distinct messages and counts any others under `(other)`. **`toolErrorMessages`** does the same for `isError` results, using the first text block of each, cut to 200 characters, so a run where every call returned `rate limited` says so.
* **Latency** is measured per call on the client, in milliseconds. `latencyMs` covers the successful calls only, and `errorLatencyMs` covers the failed ones, so failures that return instantly can't make a struggling server look fast. Either is `null` when it has no calls. `throughput` counts every completed call per second, and `okThroughput` counts only the successful ones.
* **Percentiles** are `p50`, `p90`, `p95`, `p99` and `p999` (the 99.9th), by nearest rank. Memory stays bounded however long the run: the first 10,000 latencies of each kind are kept exactly, so a short run's percentiles are exact, and later ones fold into a histogram whose percentiles are within 1% of the exact value. `min`, `max` and `mean` are always exact.
* **`plannedStarts`, `droppedSlots` and `achievedRate`** appear only with `--load-rate`. Starts follow an even `1/rate` grid. A slot missed because every worker was busy is dropped rather than made up later, so a stall is never followed by a burst. As a result, a server too slow for the target rate can report healthy latency while most of the planned load never ran. When fewer than 90% of `plannedStarts` were started, a warning therefore goes to stderr (dropped by `--quiet`). To fix that, raise `--load-concurrency`, lower the rate, or switch to [open loop](#open-loop). Rates in the high hundreds per second and above are reached only approximately.
* **`stoppedEarly`** appears when the run ended before its bounds, with a `reason` and a `detail`. See [When a run fails or stops](#when-a-run-fails-or-stops).
* **Other blocks** appear only when the mode that fills them is on: `steps` for a scenario, `stages` for a stepped run, `intervals` and `warmup` for those flags, `openLoop`, `connections`, `churn`, `fanout` and `workers`. A default run's summary has none of them.
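
To make the latency and error-rate rules above concrete, here is a minimal sketch of the exact (up to 10,000 samples) case. The names `latency_block` and `summarize` are hypothetical, and the histogram fallback is left out.

```python
# Percentiles in tenths of a percent, so the rank uses integer arithmetic only.
PER_MILLE = {"p50": 500, "p90": 900, "p95": 950, "p99": 990, "p999": 999}


def latency_block(samples_ms):
    """Hypothetical helper: nearest-rank percentiles, or None with no samples."""
    if not samples_ms:
        return None
    ordered = sorted(samples_ms)
    block = {"min": ordered[0], "mean": sum(ordered) / len(ordered)}
    for name, per_mille in PER_MILLE.items():
        rank = -(-per_mille * len(ordered) // 1000)  # ceiling division
        block[name] = ordered[rank - 1]
    block["max"] = ordered[-1]
    return block


def summarize(calls):
    """Hypothetical helper: calls are (outcome, latency_ms) pairs."""
    ok = [ms for outcome, ms in calls if outcome == "ok"]
    failed = [ms for outcome, ms in calls if outcome != "ok"]
    rate = round(len(failed) / len(calls), 4)
    return {
        "requests": len(calls),
        "errorRate": rate,
        "latencyMs": latency_block(ok),
        "errorLatencyMs": latency_block(failed),
    }


# 100 successes taking 1 to 100 ms, and 100 failures that return in 0.1 ms.
calls = [("ok", float(ms)) for ms in range(1, 101)] + [("error", 0.1)] * 100
summary = summarize(calls)
print(summary["errorRate"], summary["latencyMs"]["p50"])  # 0.5 50.0
```

Pooling all 200 samples would put the p50 at 0.1 ms, which is the distortion the separate `errorLatencyMs` block avoids.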

`--load-duration` stops new calls, but calls in flight are allowed to finish, so `elapsedMs` can exceed the window by up to one call's latency. A run that reaches its `--load-duration` is measured over at least that whole window, so a `--load-rate 1` run over five seconds reports 1 call per second. Each call is still bounded by the server's request timeout (`requestTimeout` in the catalog or config file).
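
A short sketch shows why the window matters at low rates. It assumes the first call starts at time zero and that each call takes 10 ms, and the function name `throughput` is hypothetical.

```python
def throughput(completed, last_finish_s, window_s=None):
    """Hypothetical helper: completed calls per second of measured time."""
    # A run that reached its duration is measured over at least that window.
    elapsed_s = last_finish_s if window_s is None else max(last_finish_s, window_s)
    return completed / elapsed_s


# Assumption: starts at 0, 1, 2, 3 and 4 s, each call taking 10 ms.
print(round(throughput(5, 4.01), 2))      # 1.25, measured to the last finish only
print(throughput(5, 4.01, window_s=5.0))  # 1.0, measured over the whole window
```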

## Watching a run

* **Progress.** Every `--load-progress` seconds a line goes to stderr with the totals so far, plus the completion rate and the p50 and p99 of the successful calls over the last interval, such as `[load 12.0s] 1234 calls (1230 ok, 4 failed), 102.3/s, p50 12.1 / p99 40.2 ms`. It is prefixed `warm-up` during a warm-up and `stage N` in a stepped run. `--quiet` turns it off, and it never reaches stdout.
* **Time series.** `--load-interval <sec>` adds an `intervals` array: the run's calls bucketed by completion time, one entry per interval with empty ones included, so a GC pause or a slow leak in the middle of a run shows instead of averaging away. Each entry has `startMs` and `endMs`, then the same counts, rates, latencies and message tallies as the totals.
* **Warm-up.** `--load-warmup <sec>` runs that long first, over the same connections, and leaves those calls out of every figure. `--load-duration` and `--load-requests` bound the measured part only, and `warmup` reports what the warm-up ran. If the warm-up stops early, the run ends there and nothing is measured. `--load-warmup` is refused with `--load-steps` and `--load-ramp`, where the first stage already plays that part.
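
The time-series bucketing can be sketched as follows, counting only `requests` per entry. The name `bucket_intervals` is hypothetical.

```python
import math


def bucket_intervals(completions_ms, interval_ms, elapsed_ms):
    """Hypothetical helper: count calls per interval by completion time."""
    count = max(1, math.ceil(elapsed_ms / interval_ms))
    # Create every bucket up front so that empty intervals are kept.
    buckets = [
        {
            "startMs": i * interval_ms,
            "endMs": (i + 1) * interval_ms,
            "requests": 0,
        }
        for i in range(count)
    ]
    for done_ms in completions_ms:
        index = min(int(done_ms // interval_ms), count - 1)
        buckets[index]["requests"] += 1
    return buckets


intervals = bucket_intervals([100, 200, 900, 2500], 1000, 3000)
print([entry["requests"] for entry in intervals])  # [3, 0, 1]
```

The `0` in the middle is a stall that a single average over the run would hide.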

## Saving every call

In the CLI, with `--load`, `--output <path>` writes one NDJSON line per measured call, for analysis the summary can't do: your own histogram, a scatter over time, or a join against server logs. The summary still goes to stdout.

```json theme={null}
{"seq":17,"worker":3,"startMs":412.5,"latencyMs":14.218,"outcome":"ok"}
{"seq":18,"worker":0,"startMs":415.02,"latencyMs":30001.4,"outcome":"error","message":"Request timed out"}
```

* `seq` is the run-wide call number and `worker` is the worker that made the call. `startMs` is measured from the start of the run, or of the stage in a stepped run.
* `outcome` is `ok`, `tool_error` (with the result's text as `message`) or `error` (with the thrown message). A scenario adds `step`, and a stepped run adds `stage`.
* Lines are in completion order. Warm-up calls are not written.
* `--output-format` is refused with `--load`. A file that can't be written exits `1` (`output_write_failed`) after the summary is printed.
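
As one example of such analysis, this sketch tallies failed calls by the second in which they finished, using the two sample lines above. The name `failures_per_second` is hypothetical, and it assumes a run without stages, so that every `startMs` shares one origin.

```python
import json
from collections import Counter


def failures_per_second(lines):
    """Hypothetical helper: failed calls keyed by the second they finished in."""
    tally = Counter()
    for line in lines:
        if not line.strip():
            continue
        call = json.loads(line)
        if call["outcome"] != "ok":  # counts both tool_error and error
            # Assumption: no stages, so startMs is relative to the run's start.
            finished_ms = call["startMs"] + call["latencyMs"]
            tally[int(finished_ms // 1000)] += 1
    return tally


sample = [
    '{"seq":17,"worker":3,"startMs":412.5,"latencyMs":14.218,"outcome":"ok"}',
    '{"seq":18,"worker":0,"startMs":415.02,"latencyMs":30001.4,'
    '"outcome":"error","message":"Request timed out"}',
]
print(dict(failures_per_second(sample)))  # {30: 1}
```

An open file object works as `lines` too, so a large output file is read one line at a time.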

## Varying the arguments

A server that caches results or dedupes identical requests looks far faster under one fixed argument than under real traffic. There are two ways to vary each call's arguments, and they can be combined:

```bash theme={null}
# a distinct id per call, and a random page from 1 to 50
mcp-inspector --cli <server> --method tools/call --tool-name lookup \
  --tool-arg id=user-{{seq}} --tool-arg page={{rand:1-50}} --load --load-requests 1000

# one argument object per line of args.ndjson, in turn
mcp-inspector --cli <server> --method tools/call --tool-name search \
  --load --load-args-file args.ndjson --load-duration 30
```

**Placeholders** work in any string value of a call's arguments (`--tool-arg`, `--tool-args-json`, an args-file row, and a scenario step's `args` and `uri`), and only in a `--load` run:

| Placeholder | Becomes |
| - | - |
| `{{seq}}` | The call's number in start order, from `1`. |
| `{{worker}}` | The index of the worker making it, from `0`. |
| `{{uuid}}` | A fresh random UUID (v4). |
| `{{rand:<min>-<max>}}` | A random integer from `min` to `max`, inclusive. |

A value that is exactly one numeric placeholder, like `page={{rand:1-50}}`, is sent as a number, so an integer-typed argument receives an integer. A placeholder inside other text, like `user-{{seq}}`, yields a string. Anything else in double braces is sent as written, so an argument that is itself a template is untouched. A `{{rand:…}}` with reversed or out-of-range bounds exits `1` (`load_args_invalid`) before anything connects. A `--tool-arg` value with no placeholder is typed by the tool's `inputSchema`, exactly as in a single [`tools/call`](/docs/2026-07-28/tools/inspector/cli), so `zip=10001` reaches a string-typed property as `"10001"`.
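
The typing rule can be sketched in a few lines. The name `expand` and the regular expression are hypothetical, the bounds are assumed to be non-negative, and the up-front bounds check is left out.

```python
import random
import re
import uuid

# Assumption: rand bounds are non-negative integers that were already validated.
PLACEHOLDER = re.compile(r"\{\{(seq|worker|uuid|rand:(\d+)-(\d+))\}\}")


def expand(value, seq, worker):
    """Hypothetical helper: substitute placeholders in one string value."""

    def resolve(match):
        name = match.group(1)
        if name == "seq":
            return seq
        if name == "worker":
            return worker
        if name == "uuid":
            return str(uuid.uuid4())
        return random.randint(int(match.group(2)), int(match.group(3)))

    whole = PLACEHOLDER.fullmatch(value)
    if whole:
        return resolve(whole)  # exactly one placeholder keeps its own type
    # Inside other text the result is a string; unknown braces never match.
    return PLACEHOLDER.sub(lambda match: str(resolve(match)), value)


print(repr(expand("{{seq}}", 7, 0)))       # 7
print(repr(expand("user-{{seq}}", 7, 0)))  # 'user-7'
print(repr(expand("{{name}}", 7, 0)))      # '{{name}}'
```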

**`--load-args-file <file>`** is NDJSON, one JSON object per line. Each call takes the next row in turn, starting over after the last (or a random row with `--load-args-random`), and merges it over the `--tool-arg` and `--tool-args-json` arguments, with the row winning on a shared key. Placeholders inside a row are substituted too. A file that can't be read, or a line that isn't a JSON object, exits `1` (`load_args_invalid`). The flag can't be combined with `--load-scenario`, whose steps carry their own `args`.
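
A minimal sketch of the cycling and merging, without placeholder substitution. The name `argument_stream` is hypothetical.

```python
import itertools
import json


def argument_stream(base_args, ndjson_lines):
    """Hypothetical helper: one merged argument object per call, forever."""
    rows = []
    for number, line in enumerate(ndjson_lines, start=1):
        row = json.loads(line)
        if not isinstance(row, dict):
            raise ValueError(f"line {number} is not a JSON object")
        rows.append(row)
    # The row comes last, so it wins a shared key.
    return ({**base_args, **row} for row in itertools.cycle(rows))


stream = argument_stream(
    {"query": "mcp", "limit": 10},
    ['{"query": "oauth"}', '{"limit": 50}'],
)
first_three = list(itertools.islice(stream, 3))
print(first_three[1])  # {'query': 'mcp', 'limit': 50}
```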

## Scenarios

Real traffic is rarely one tool with fixed arguments. `--load-scenario <file>` runs a weighted mix of `tools/call`, `resources/read` and `prompts/get` steps over the same connections and bounds:

```json theme={null}
{
  "steps": [
    {
      "name": "search",
      "method": "tools/call",
      "tool": "search",
      "args": { "query": "mcp" },
      "weight": 7
    },
    { "method": "resources/read", "uri": "docs://readme", "weight": 2 },
    {
      "method": "prompts/get",
      "prompt": "summarize",
      "args": { "style": "short" },
      "weight": 1
    }
  ]
}
```

```bash theme={null}
mcp-inspector --cli <server> --method tools/call \
  --load --load-scenario scenario.json --load-duration 30 --load-concurrency 20
```

* **The file** is that object or a bare array of steps. Each step has a `method` and what it calls (`tool`, `uri` or `prompt`), plus optional `args` (tools and prompts), `meta` (the request's `_meta`), `weight` (a positive number, default `1`) and `name`. Any other key is an error, so a typo such as `"argument"` fails the run instead of silently sending no arguments. Every problem with the file exits `1` (`load_scenario_invalid`) before anything connects.
* **The mix is exact, not random.** Steps are picked by smooth weighted round-robin, so weights `7:2:1` start exactly 7, 2 and 1 calls in every 10, interleaved, and two runs of the same scenario are comparable.
* **The summary** keeps its totals at the top level, so the thresholds judge the whole mix, and adds a `steps` array with each step's `name`, `method`, `target` and `weight` followed by the same counts, rates, latencies and messages as the totals, for that step alone.
* **Tools are checked up front; resources and prompts are not.** A missing tool exits `5` (`tool_not_found`) before the clock starts. A server may serve URIs or prompts it doesn't list, so a bad one shows up as that step's `errors`.
* `--load-scenario` replaces `--tool-name`, `--tool-arg`, `--tool-args-json` and `--tool-metadata`, so combining it with any of them is refused. `--method tools/call` is still required, since it selects the load mode.
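
The following sketch shows the common form of smooth weighted round-robin on the `7:2:1` mix. The function name and the step labels `read` and `prompt` are hypothetical, and breaking ties in favor of the earlier step is an assumption, so the Inspector's exact order may differ.

```python
from itertools import islice


def smooth_weighted_round_robin(weights):
    """Hypothetical helper: yield step names in proportion to their weights."""
    total = sum(weights.values())
    credit = dict.fromkeys(weights, 0)
    while True:
        for name, weight in weights.items():
            credit[name] += weight  # every step earns its weight each round
        # Assumption: max() keeps the earlier step on a tie.
        chosen = max(credit, key=credit.get)
        credit[chosen] -= total  # the chosen step pays back one full round
        yield chosen


mix = {"search": 7, "read": 2, "prompt": 1}
order = list(islice(smooth_weighted_round_robin(mix), 10))
print(" ".join(order))
# search search read search search prompt search search read search
```

After ten picks every credit is back to zero, so the same sequence repeats and each block of ten has the same mix.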

## Stepped and ramped load

One concurrency or rate shows how a server behaves at one load level. To find where latency or errors start climbing, run consecutive stages at rising levels in one run, with one summary row per stage:

```bash theme={null}
# concurrency 10, 25, 50, then 100, 30 seconds each
mcp-inspector --cli <server> --method tools/call --tool-name search \
  --tool-arg query=mcp --load --load-steps 10,25,50,100 --load-step-duration 30

# rate from 50/s to 500/s over two minutes in 10 s stairs, over 200 workers,
# stopping at the first stage whose p99 tops 250 ms
mcp-inspector --cli <server> --method tools/call --tool-name search \
  --tool-arg query=mcp --load --load-ramp 50:500:120 --load-step-duration 10 \
  --load-step-by rate --load-concurrency 200 --load-max-p99 250 --load-stop-on-breach
```

* **`--load-steps <list>`** runs one stage per level. **`--load-ramp <from>:<to>:<sec>`** is a staircase of `sec / --load-step-duration` stages with levels spaced evenly from `from` to `to`, both included. Stairs rather than a continuous ramp give every level enough time to measure and a row of its own.
* **`--load-step-by`** says what a level sets. `concurrency` (the default) is calls in flight, so `--load-concurrency` is refused. `rate` is calls started per second over a fixed pool of `--load-concurrency` workers, so `--load-rate` is refused.
* **Each stage runs for `--load-step-duration`** seconds (default `10`), so `--load-duration` and `--load-requests` are refused. Connections are opened once and serve every stage.
* **The summary** keeps its totals at the top level, across every stage, and adds a `stages` array with one full summary per stage that ran, each carrying `stage`, `stepBy` and `level`.
* **Any early stop ends the run.** With `--load-stop-on-breach`, which needs a [threshold](#thresholds), the first stage that breaches one also ends it, with `stoppedEarly.reason` `threshold_breached`. Without that flag, every stage runs, and the run still exits `10` if any stage breached.
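
The levels of the `50:500:120` ramp above can be worked out with a short sketch. The name `ramp_levels` is hypothetical, and the levels are printed to one decimal place for display only.

```python
def ramp_levels(spec, step_duration_s=10):
    """Hypothetical helper: stage levels for a <from>:<to>:<sec> ramp."""
    start, end, seconds = (float(part) for part in spec.split(":"))
    stages = int(seconds / step_duration_s)  # 120 / 10 = 12 stages here
    if stages < 2:
        raise ValueError("including both ends needs at least two stages")
    # n stages have n - 1 gaps, because both ends are included.
    gap = (end - start) / (stages - 1)
    return [start + i * gap for i in range(stages)]


print([round(level, 1) for level in ramp_levels("50:500:120")])
# [50.0, 90.9, 131.8, 172.7, 213.6, 254.5, 295.5, 336.4, 377.3, 418.2, 459.1, 500.0]
```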

## Open loop

By default `--load-rate` is closed-loop: a slot that no worker is free to take is dropped, so a server too slow for the rate is sent fewer requests and its latency looks healthier than its users would see. `--load-open-loop` keeps the rate grid as the arrival schedule instead:

* **No slot is dropped while the run lasts.** A slot that comes due while every worker is busy waits, and starts as soon as one frees.
* **Each call is timed from its scheduled start**, so the wait for a worker counts in its latency, and queueing behind a slow server shows in `latencyMs`.
* `--load-concurrency` still caps the calls in flight. Slots still waiting when the window closes are reported in `droppedSlots`, and the summary carries `"openLoop": true`.
* The flag needs either `--load-rate` or `--load-step-by rate`. With the latter, every stage runs open loop.
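
A small simulation illustrates the difference. It assumes a fixed service time, a grid that starts at zero, and a closed-loop worker that waits for the next slot once it frees. The name `simulate` and all the numbers are hypothetical.

```python
import heapq


def simulate(gap_ms, window_ms, workers, service_ms, open_loop):
    """Hypothetical model: return (latencies_ms, dropped_slots)."""
    free_at = [0] * workers  # min-heap of the times workers become free
    latencies, dropped = [], 0
    for slot in range(0, window_ms, gap_ms):
        start = max(slot, free_at[0])
        must_wait = start > slot
        # Closed loop drops a slot with no free worker. Open loop drops it
        # only if it is still waiting when the window closes.
        if (must_wait and not open_loop) or start >= window_ms:
            dropped += 1
            continue
        done = start + service_ms  # assumption: every call takes the same time
        heapq.heapreplace(free_at, done)
        latencies.append(done - slot)  # timed from the scheduled start
    return latencies, dropped


# 10 calls/s for 1 s, one worker, a server that needs 250 ms per call.
print(simulate(100, 1000, 1, 250, open_loop=False))  # ([250, 250, 250, 250], 6)
print(simulate(100, 1000, 1, 250, open_loop=True))   # ([250, 400, 550, 700], 6)
```

Both modes complete four calls here, but only the open-loop latencies show the queue growing.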

## When a run fails or stops

The tool is looked up once before the clock starts, so a missing tool exits `5` instead of reporting a 100% error rate. Otherwise a completed run exits `0` whatever its error rate, because the summary is the result, unless a [threshold](#thresholds) is set.

A server that dies mid-run would otherwise turn the rest of the window into thousands of instant failures, so the run stops early once 50 calls in a row have thrown, or calls have done nothing but throw for a full second. Only thrown calls count: a tool error is the server answering. The summary covers what completed and carries `"stoppedEarly": { "reason": "consecutive_errors" }`, with a warning on stderr. The exit code is unchanged.
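
The 50-in-a-row stop condition can be sketched as one streak counter. The class name `EarlyStop` is hypothetical, and the one-second condition is left out.

```python
class EarlyStop:
    """Hypothetical helper: decide when consecutive throws should end a run."""

    def __init__(self, max_streak=50):
        self.max_streak = max_streak
        self.streak = 0

    def record(self, outcome):
        """Record one finished call and return True if the run should stop."""
        if outcome != "error":
            self.streak = 0  # ok and tool_error both mean the server answered
            return False
        self.streak += 1
        return self.streak >= self.max_streak


guard = EarlyStop()
print(any(guard.record("error") for _ in range(49)))  # False
print(guard.record("error"))                          # True, the 50th throw
```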

The first Ctrl+C or SIGTERM stops new calls, lets the in-flight ones finish, prints the summary of what completed with `stoppedEarly.reason` `interrupted`, and exits `130` (envelope `code` `interrupted`) without checking any threshold. A second Ctrl+C exits `130` immediately.

A load run does not prompt for OAuth step-up. A tool that needs scopes the session lacks fails every call, and the challenge shows in `errorMessages`. Run one plain `tools/call` of the tool first to grant the scopes, then load-test it.

## Thresholds

Set a threshold to gate a CI job on the run without parsing the summary:

```bash theme={null}
# fail the job if more than 1% of calls fail, or p99 is above 250 ms
mcp-inspector --cli <server> --method tools/call --tool-name search \
  --tool-arg query=mcp --load --load-requests 1000 \
  --load-max-error-rate 0.01 --load-max-p99 250
```

| Flag | Exits `10` when | Envelope `code` |
| - | - | - |
| `--load-max-error-rate <fraction>` | The share of failed calls is above this value (`0` to `1`). | `load_error_rate_exceeded` |
| `--load-max-p50 <ms>` | The p50 latency of the successful calls is above this many milliseconds. | `load_p50_exceeded` |
| `--load-max-p95 <ms>` | The same, for p95. | `load_p95_exceeded` |
| `--load-max-p99 <ms>` | The same, for p99. | `load_p99_exceeded` |
| `--load-min-throughput <n>` | Fewer than this many calls per second succeeded (`okThroughput`). | `load_throughput_below` |

* The full summary prints first either way. A breach then exits `10` with an error envelope on stderr. When several are breached, the message lists them all and the `code` names the first in the table's order.
* A value equal to the threshold passes. The error-rate check uses the exact share of failed calls (`toolErrors` plus `errors`, over `requests`), not the rounded `errorRate`, so `--load-max-error-rate 0` fails on a single failure.
* The latency checks judge the successful calls, so a run where half the calls fail instantly can't pass on the speed of its failures. A run where no call succeeded has no latency to compare, and fails. `--load-min-throughput` likewise counts only successful calls.
* A [stepped run](#stepped-and-ramped-load) is judged stage by stage, and the message names the first stage that breached.
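
These rules can be sketched against a parsed summary. The name `breaches` and the keys of `limits` are hypothetical, and the sketch assumes an unstepped run with at least one request.

```python
def breaches(summary, limits):
    """Hypothetical helper: breached envelope codes, in the table's order."""
    codes = []
    if "error_rate" in limits:
        # Use the exact share of failures, not the rounded errorRate field.
        failed = summary["toolErrors"] + summary["errors"]
        if failed / summary["requests"] > limits["error_rate"]:  # assumes requests > 0
            codes.append("load_error_rate_exceeded")
    latency = summary["latencyMs"]  # None when no call succeeded
    for name in ("p50", "p95", "p99"):
        if name in limits and (latency is None or latency[name] > limits[name]):
            codes.append(f"load_{name}_exceeded")
    if "min_throughput" in limits and summary["okThroughput"] < limits["min_throughput"]:
        codes.append("load_throughput_below")
    return codes


# Made-up run: one failure in 100,000 calls, so errorRate rounds to 0.0.
run = {
    "requests": 100_000,
    "toolErrors": 0,
    "errors": 1,
    "errorRate": 0.0,
    "okThroughput": 900.0,
    "latencyMs": {"p50": 12.0, "p95": 80.0, "p99": 250.0},
}
print(breaches(run, {"error_rate": 0, "p99": 250}))  # ['load_error_rate_exceeded']
```

The p99 equals its limit and passes, while the single failure breaches a limit of `0` despite the rounded `errorRate`.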

## Comparing against a baseline

An absolute threshold has to be picked, and re-picked as the server changes. To gate on "no worse than last time" instead, save one run's summary and compare later runs against it:

```bash theme={null}
# on the release: save the summary
mcp-inspector --cli <server> --method tools/call --tool-name search \
  --tool-arg query=mcp --load --load-duration 30 --format json > baseline.json

# on each change: the same run, failing if anything is more than 10% worse
mcp-inspector --cli <server> --method tools/call --tool-name search \
  --tool-arg query=mcp --load --load-duration 30 \
  --load-baseline baseline.json --load-max-regression 10%
```

* **Four figures are compared:** p50 and p99 of the successful calls and `okThroughput` by relative change, and the error rate in percentage points, since a healthy baseline's error rate is usually `0` and any relative change from it is infinite.
* **The comparison prints on stderr** after the summary, one line per figure (dropped by `--quiet`). Without `--load-max-regression` it only reports. With it, a figure worse than the baseline by more than the budget exits `10` (`load_regression`). Absolute thresholds are judged first.
* **The two runs must have the same shape:** the same tool or scenario steps, concurrency, duration, request count, rate, open loop, connections, churn and stages. Otherwise the run exits `1` (`load_baseline_mismatch`) and lists every difference, rather than comparing numbers that mean different things. A stepped run is compared stage by stage.
* **The baseline is read before anything connects.** Either JSON shape is accepted: the CLI's `{ "result": … }` envelope, or the bare summary that mcpdo and a piped run print. A file that isn't a summary, or a baseline run that stopped early, exits `1` (`load_baseline_invalid`).
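
A minimal sketch of the four comparisons, with made-up figures. The names `worse_by` and `regressions` are hypothetical, the shape checks are left out, and applying the same budget number to the error rate's percentage points is an assumption.

```python
def worse_by(baseline_doc, current_doc):
    """Hypothetical helper: how much worse each figure got (positive is worse)."""
    # Accept the {"result": ...} envelope or the bare summary.
    base = baseline_doc.get("result", baseline_doc)
    cur = current_doc.get("result", current_doc)
    change = {}
    for name in ("p50", "p99"):  # higher latency is worse, in percent
        before, after = base["latencyMs"][name], cur["latencyMs"][name]
        change[name] = (after - before) / before * 100
    before, after = base["okThroughput"], cur["okThroughput"]
    change["okThroughput"] = (before - after) / before * 100  # lower is worse
    # Percentage points, so a baseline of 0 needs no division.
    change["errorRate"] = (cur["errorRate"] - base["errorRate"]) * 100
    return change


def regressions(baseline_doc, current_doc, budget):
    """Assumption: one budget covers both percent and percentage points."""
    change = worse_by(baseline_doc, current_doc)
    return [name for name, amount in change.items() if amount > budget]


baseline = {"result": {"latencyMs": {"p50": 10.0, "p99": 50.0},
                       "okThroughput": 1000.0, "errorRate": 0.0}}
current = {"latencyMs": {"p50": 10.5, "p99": 60.0},
           "okThroughput": 950.0, "errorRate": 0.002}
print(regressions(baseline, current, budget=10))  # ['p99']
```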

## Multiple sessions

By default all calls share one connection, so a run measures how a server copes with concurrent requests on a single session. `--load-connections <n>` opens `n` independent connections with the same transport, headers and OAuth. Use it to see per-session state, session setup cost, connection limits and contention that only appear across sessions.

* **HTTP and SSE only.** Over stdio, every connection would spawn its own server process, which tests `n` isolated servers rather than one server under `n` sessions. More than one connection over stdio exits `1` (`load_flag_conflict`).

* **`--load-concurrency` and `--load-rate` are totals across all connections.** Workers are split as evenly as the counts allow, so `--load-connections` can't exceed `--load-concurrency`.

* **Setup is excluded from latency.** Every connection opens before the clock starts. Their connect times are reported separately in `connections.connectMs`.

* **A connection that fails to open is not a call error.** The run continues on the connections that opened, and the failures are counted under `connections`, never in `errors` or `errorRate`:

  ```json theme={null}
  "connections": {
    "requested": 50,
    "opened": 48,
    "failed": 2,
    "connectMs": { "min": 8.2, "mean": 21.7, "p50": 19.4, "p90": 33.0, "p95": 38.1, "p99": 41.8, "p999": 41.8, "max": 41.8 },
    "errorMessages": [{ "message": "Too many sessions", "count": 2 }]
  }
  ```

* **OAuth.** The extra connections reuse the first connection's token and never start a sign-in of their own. Against a server that rotates refresh tokens, two connections refreshing an expired token at the same moment can lose a refresh, which shows up as call errors.
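
The even split of workers across connections might look like this. The name `split_evenly` is hypothetical.

```python
def split_evenly(workers, connections):
    """Hypothetical helper: workers per connection, differing by at most one."""
    if connections > workers:
        raise ValueError("every connection needs at least one worker")
    share, extra = divmod(workers, connections)
    # `extra` connections take one more worker.
    return [share + (1 if i < extra else 0) for i in range(connections)]


print(split_evenly(20, 3))  # [7, 7, 6]
```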

## Session churn

`--load-connections` opens its sessions once and keeps them, so it never puts session setup, per-session state or many short-lived sessions under load, although that is what a server behind a gateway mostly sees. With `--load-churn`, every worker connects, makes `--load-churn-calls` calls (default `1`), disconnects, and starts over:

```bash theme={null}
# 20 workers, each opening a fresh session for every 5 calls, for 30 s
mcp-inspector --cli https://example.com/mcp --method tools/call --tool-name search \
  --tool-arg query=mcp --load --load-concurrency 20 --load-duration 30 \
  --load-churn --load-churn-calls 5
```

* **Connecting is not in the call latency.** The sessions are reported in their own `churn` block: `opened`, `failed`, `closeFailed`, `connectMs` (handshake included) and the connect `errorMessages`. The exception is [open loop](#open-loop), where a call is timed from its scheduled start, so its latency includes the connect.
* **A session that fails to open is not a call error**, but it does count toward the early stop, so a server refusing every session stops the run in about a second.
* **HTTP and SSE only**, for the same reason as `--load-connections`, and not combined with it. Sessions use stored credentials only, so the CLI's first connection completes any sign-in.
* **`--load-rate` paces a session's turn**, connect included, so a slow handshake shifts calls off the even grid. Slots lost to failed or late connects show as `droppedSlots`.
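
One worker's closed-loop churn cycle can be sketched as below, with connect time and call latency on separate clocks. `churn_worker`, `FakeSession` and `fake_connect` are hypothetical stand-ins rather than Inspector or SDK APIs, and the loop is bounded by a session count instead of a duration to keep it short.

```python
import time


def churn_worker(connect, sessions, calls_per_session=1):
    """Hypothetical helper: connect, call, disconnect, repeat."""
    churn = {"opened": 0, "failed": 0, "connectMs": []}
    latency_ms = []
    for _ in range(sessions):  # assumption: bounded by count, not by duration
        began = time.perf_counter()
        try:
            session = connect()
        except ConnectionError:
            churn["failed"] += 1  # a failed open is not a call error
            continue
        churn["opened"] += 1
        churn["connectMs"].append((time.perf_counter() - began) * 1000)
        try:
            for _ in range(calls_per_session):
                began = time.perf_counter()  # the call clock starts after connect
                session.call()
                latency_ms.append((time.perf_counter() - began) * 1000)
        finally:
            session.close()
    return churn, latency_ms


class FakeSession:
    """Hypothetical stand-in for a real client session."""

    def call(self):
        pass

    def close(self):
        pass


def fake_connect():
    time.sleep(0.02)  # pretend the handshake takes about 20 ms
    return FakeSession()


churn, latency_ms = churn_worker(fake_connect, sessions=3, calls_per_session=5)
print(churn["opened"], len(latency_ms))  # 3 15
```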

## Notification fan-out

A request's latency says nothing about what it costs a server to fan `notifications/resources/updated` out to many subscribers, or how long each one waits. `--load-subscribe <uri>` opens `--load-subscribers` sessions (default `1`), subscribes each to the resource, and measures the notifications instead:

```bash theme={null}
# 50 subscribers; each call of update_doc should notify all of them
mcp-inspector --cli https://example.com/mcp --method tools/call \
  --tool-name update_doc --tool-arg id=1 --load --load-requests 100 \
  --load-subscribe docs://1 --load-subscribers 50

# no trigger: listen for 30 s to the server's own updates
mcp-inspector --cli https://example.com/mcp --method tools/call --load \
  --load-subscribe feed://live --load-subscribers 50 --load-duration 30
```

* **Triggered,** with a tool or scenario: each successful call is expected to update the resource once. Triggers run one at a time (`--load-concurrency` must be `1`), so each notification can be matched to its call, and delivery latency runs from that call's start.
* **Passive,** with no tool: nothing is called. The run listens for `--load-duration`, and delivery latency runs from the first subscriber's receipt of each update, so it measures the spread of the fan-out rather than its absolute cost.
* **After the run**, subscribers get `--load-subscribe-wait` seconds (default `2`) to catch up, and whatever hasn't arrived by then is missed. The `fanout` block reports `updates` (expected per subscriber), `delivered`, `missed`, `sessionsMissed`, `unexpected`, `deliveryMs`, and the setup costs `connectMs` and `subscribeMs`.
* A session that fails to open or subscribe is counted in `failed`, and the run continues with the rest. More than one subscriber needs an HTTP or SSE server, and the extra sessions use stored credentials only. Fan-out can't be combined with `--load-connections`, `--load-churn`, stepped load, `--load-warmup` or `--load-open-loop`.
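
The two modes start the delivery clock at different points, which this sketch shows on made-up arrival times. The name `fanout` and the `samples_ms` key are hypothetical. It assumes each notification is already matched to its update.

```python
def fanout(receipts, updates, call_start_ms=None):
    """Hypothetical helper. receipts holds one {update: arrival_ms} per subscriber."""
    samples_ms, missed = [], 0
    for update in range(updates):
        arrivals = [seen[update] for seen in receipts if update in seen]
        missed += len(receipts) - len(arrivals)
        if not arrivals:
            continue
        # Triggered: time from the call's start. Passive: from the first receipt.
        origin = min(arrivals) if call_start_ms is None else call_start_ms[update]
        samples_ms += [arrival - origin for arrival in arrivals]
    return {"delivered": len(samples_ms), "missed": missed, "samples_ms": samples_ms}


# Three subscribers and two updates; the third subscriber misses update 1.
receipts = [{0: 40, 1: 140}, {0: 45, 1: 150}, {0: 60}]
print(fanout(receipts, 2, call_start_ms=[0, 100])["samples_ms"])  # [40, 45, 60, 40, 50]
print(fanout(receipts, 2)["samples_ms"])                          # [0, 5, 20, 0, 10]
```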

## Multiple generator processes

One Node process can generate only so much traffic, so at high load the Inspector itself, rather than the server, can become the bottleneck. In the CLI, `--load-workers <n>` spreads one run over `n` generator processes:

```bash theme={null}
# 400 in flight, 4000 calls/s, over 4 generator processes
mcp-inspector --cli https://example.com/mcp --method tools/call --tool-name search \
  --tool-arg query=mcp --load --load-concurrency 400 --load-rate 4000 \
  --load-duration 60 --load-workers 4
```

* **One run, split.** The CLI connects once, so any sign-in happens before a worker starts, then re-runs its own command as `n` child processes. Each takes an even share of `--load-concurrency`, `--load-requests` and `--load-rate`, and connects with stored credentials only. Everything else, such as the duration, warm-up, scenario and argument rows, applies to every worker as given.
* **One summary, merged exactly.** The workers send back their counts, error tallies and latency histograms, and the CLI merges them as if one recorder had seen every call. The summary gains `"workers": n`, and thresholds and baselines judge the merged result.
* **One stop reaches every worker.** If one worker stops early, the CLI stops the rest with the same `stoppedEarly` reason. Ctrl+C stops them all and still prints the merged summary. If a worker fails outright, the run exits with that worker's exit code (`load_worker_failed`) once the rest have stopped.
* **The rate and the mix hold across processes.** Each worker's rate grid is offset so the processes interleave into one even spacing, and `{{seq}}` and `{{worker}}` stay unique across them. Progress lines add up every worker's latest report, with the slowest worker's p50 and p99, while the final summary's latencies are exact.
* `n` can't exceed `--load-concurrency` or `--load-requests`. HTTP and SSE only, since each worker opens its own session. Not combined with stepped load, `--load-interval`, `--load-connections`, `--load-churn`, `--load-subscribe` or `--output`. mcpdo has no `--load-workers`, because its run happens inside the daemon on the connection it holds.
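
One way to get offset grids is to give each process every `n`th slot of a shared grid, sketched here for 4000 calls per second over 4 processes. The name `process_slots` is hypothetical.

```python
def process_slots(rate, processes, index, count):
    """Hypothetical helper: start_ms for one process's first slots."""
    slots = []
    for k in range(count):
        # Process `index` owns every `processes`-th global slot.
        slot = index + k * processes
        slots.append(slot * 1000 / rate)
    return slots


print(process_slots(4000, 4, index=1, count=2))  # [0.25, 1.25]

# Merged, the four 1 ms grids form one even 0.25 ms grid.
merged = sorted(s for i in range(4) for s in process_slots(4000, 4, i, 2))
print(merged)  # [0.0, 0.25, 0.5, 0.75, 1.0, 1.25, 1.5, 1.75]
```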

## On an mcpdo connection

`mcpdo tools/call --load` takes every flag above except `--output` and `--load-workers`. The default `--format text` prints the same readable summary table as the CLI, with progress lines on stderr during the run. As with every other mcpdo command, `--format json` prints the object itself with no `{ "result": … }` envelope, and it asks the daemon for no progress lines. A breached threshold or baseline exits `10` after the summary is printed, with the same envelope `code` the CLI uses.

How a run differs on a daemon connection:

* **The run happens inside the daemon**, on the connection's live client with its transport, headers and OAuth tokens. The `mcpdo` process makes one round trip for the whole run, so a long `--load-duration` or a long staircase of stages is not cut off. The connection's request timeout still applies to each call.
* **Files are read by `mcpdo`, not the daemon.** A `--load-scenario`, `--load-args-file` or `--load-baseline` path is relative to your working directory. The parsed contents travel to the daemon with the run.
* **Later commands on the same connection wait for it.** A connection runs [one call at a time](/docs/2026-07-28/tools/inspector/mcpdo#addressing-a-connection), and the load run is one call, so a `tools/list` sent mid-run starts when the run ends. Other connections, and a `logging/tail` or `resources/subscribe` stream that is already running, are unaffected.
* **Ctrl+C ends the run.** No more calls start and the in-flight ones are cancelled, so the connection is free at once. No summary is printed, since the caller has gone.
* **A dropped connection ends the run early** with a summary of what completed, marked `"stoppedEarly": { "reason": "connection_lost" }`. Calls that were in flight when it dropped count as `errors`, under `errorMessages` as `AbortError: load run stopped: <detail>`. A server that keeps failing calls while the connection stays up stops the run with `consecutive_errors`, as in the CLI. The next command revives the connection as usual.
* **Extra sessions open inside the daemon.** `--load-connections`, `--load-churn` and `--load-subscribers` open their sessions from the connection's stored settings, using stored credentials only, so connect first. The connection's own client is always the first session. The extras never appear in `connections/list`, and they close when the run ends.
* **A connection already subscribed to the `--load-subscribe` resource**, through a running `resources/subscribe` stream, is listened on during the run and left subscribed after it.
* **Elicitations are cancelled.** No call can be answered in the middle of a run, so a server that elicits during one sees each request cancelled. Use `connect --elicit off` to keep the server from asking.