# mcpdo connection client
Source: https://modelcontextprotocol.io/docs/2026-07-28/tools/inspector/mcpdo

Connect to an MCP server once, then run many commands against that named connection

`mcpdo` is an **experimental** command-line client that ships in the `@modelcontextprotocol/inspector` package alongside `mcp-inspector`. Where the [CLI client](/docs/2026-07-28/tools/inspector/cli) connects, runs one `--method` and disconnects, `mcpdo` **connects once** and keeps the connection open, so you can run many commands against it from any shell, the way `ssh-agent` keeps keys loaded.

| | `mcp-inspector --cli` | `mcpdo` |
| - | - | - |
| **Lifecycle** | Connect, one `--method`, disconnect | Connect once, many commands |
| **State** | None between runs | Named connections held by a daemon |
| **Best for** | CI assertions, one JSON blob per run | Exploring a server, agent tool use, multi-step flows over one session (tasks, subscriptions, elicitation) |

Connections are held by a local background daemon, `mcpdod`. `mcpdo` starts it on demand, and it exits about a minute after its last connection closes, so you never start it by hand. [The mcpdo connection daemon](/docs/2026-07-28/tools/inspector/security#the-mcpdo-connection-daemon) describes what it exposes and how it is protected.

Watch the [mcpdo tutorial video](https://www.youtube.com/watch?v=_a6eG0y156k).

## Install

`mcpdo` is a second executable (`bin`) in the same package, so install the package globally or run it through `npx -p`:

```bash theme={null}
npm install -g @modelcontextprotocol/inspector
mcpdo --help

# or without installing
npx -p @modelcontextprotocol/inspector mcpdo --help
```

## Quickstart

```bash theme={null}
mcpdo servers/list                            # catalog entries you can connect
mcpdo connect my-server                       # connect a catalog entry
mcpdo @my-server tools/list
mcpdo @my-server tools/call echo message:=hi
mcpdo @my-server resources/read file:///tmp/notes.txt
mcpdo connections/list                        # what's open
mcpdo disconnect my-server
```

### Passing arguments

`tools/call` accepts arguments in four styles, one style per call: `key:=value` positionals, `--tool-arg key=value` pairs, one inline JSON object, or `--tool-args-json`. `key:=value` and `--tool-arg` values are typed by the tool's input schema, as in the [CLI](/docs/2026-07-28/tools/inspector/cli#passing-arguments):

* A property declared `"type": "string"` gets the text as typed (`zip:=10001` sends `"10001"`).
* A `number`, `integer`, `boolean`, `object` or `array` property is JSON-parsed.
* A value that doesn't parse to the declared type is a usage error naming the key.

An inline JSON object and `--tool-args-json` are sent verbatim.
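
As a minimal sketch, here is one call written in each of the four styles. The `lookup` tool, its `zip` property (assumed to be declared `"type": "string"`), and the `show_argument_styles` wrapper are hypothetical.

```bash theme={null}
# Hypothetical wrapper around a hypothetical `lookup` tool.
# Assumption: `zip` is declared "type": "string" in the tool's input schema.
show_argument_styles() {
  # Typed by the schema, so the digits are sent as a string.
  mcpdo @my-server tools/call lookup zip:=10001
  mcpdo @my-server tools/call lookup --tool-arg zip=10001

  # Sent verbatim, so the JSON itself has to quote the value.
  mcpdo @my-server tools/call lookup '{"zip":"10001"}'
  mcpdo @my-server tools/call lookup --tool-args-json '{"zip":"10001"}'
}
```

Because the JSON styles skip schema typing, `'{"zip":10001}'` would send a number rather than a string.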

`mcpdo help`, or `mcpdo <command> --help`, prints the full, authoritative list of commands and flags.

## Choosing what to connect

`connect` takes a catalog entry name or an ad-hoc target:

```bash theme={null}
mcpdo connect my-server                        # from the default catalog
mcpdo connect my-server --config ./mcp.json    # from a read-only config file
mcpdo connect https://example.com/mcp          # ad-hoc HTTP/SSE server
mcpdo connect node build/index.js              # ad-hoc stdio server
```

The catalog and `--config` behave exactly as for the other clients (see [Configuration and flags](/docs/2026-07-28/tools/inspector/configuration#choosing-servers)): the default catalog is `~/.mcp-inspector/mcp.json`, overridable with `--catalog` or `MCP_CATALOG_PATH`. `servers/list` and `servers/show <name>` read entries from disk. `connections/*` shows what the daemon currently holds. There are no commands to edit the catalog; edit the file directly.

A stdio server runs with the working directory and command resolution of the shell that ran `connect`, not of the daemon, so relative paths and bare command names resolve as they would in that shell.
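
One way to use this from a script is to change directory in a subshell before connecting. This is a sketch: `connect_from` and the path in the usage comment are hypothetical, and the `@name` and `--` forms are the ones used elsewhere on this page.

```bash theme={null}
# Hypothetical helper: connect_from <dir> <name> <command> [args...]
connect_from() {
  local dir="$1" name="$2"
  shift 2
  # The subshell keeps the caller's working directory unchanged.
  (cd "$dir" && mcpdo connect "@$name" -- "$@")
}

# Usage (hypothetical path):
#   connect_from ~/src/my-server dev node build/index.js
```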

## Addressing a connection

A catalog connection is named after its entry. An ad-hoc one is named after its first token (`node`, `docker`, or the URL itself) unless you name it at connect time with `@name`:

```bash theme={null}
mcpdo connect @api https://example.com/mcp
```

Name the connection on each command with `@name`, or with `--connection <name>` (shorthand `--conn`). A connection named after a URL can only be addressed with `--conn <url>`, since `@name` takes only letters, digits, `_`, `.` and `-`:

```bash theme={null}
mcpdo @my-server tools/list
mcpdo --conn my-server tools/list
```

Omitting the name falls back to the most recently used connection, but only on an interactive TTY. From a script or an agent, where stdin is not a TTY, an unqualified command is an error, so that a background job never acts on whichever server you last used. Set `MCP_ALLOW_DEFAULT_CONNECTION=1` to allow the fallback anyway.
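
A script can avoid the fallback by always naming the connection. The hypothetical `mcpdo_on` helper below sketches the naming rule: it uses `@name` when the name fits the allowed characters and `--conn` otherwise.

```bash theme={null}
# Hypothetical helper: mcpdo_on <connection> <subcommand> [args...]
mcpdo_on() {
  local name="$1"
  shift
  case $name in
    # Any character outside letters, digits, _ . - (a URL, for example).
    *[!A-Za-z0-9_.-]*) mcpdo --conn "$name" "$@" ;;
    *)                 mcpdo "@$name" "$@" ;;
  esac
}

# Usage:
#   mcpdo_on my-server tools/list
#   mcpdo_on https://example.com/mcp tools/list
```

Passing `--conn` every time is simpler when names come from a variable; the branch is there to make the character rule explicit.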

`mcpdo connections/use <name>` sets the most recently used connection without sending anything to the server.

Connections **self-heal**: a dropped transport (an expired HTTP session, an exited stdio child) is re-dialed transparently on next use with the stored credentials. Only an `auth_required` error requires you to run `connect` again.
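
A non-interactive script therefore only has to handle that one case. This sketch assumes the connection is a catalog entry (so `connect <name>` works) and that the error on stderr contains the quoted string `"auth_required"`; `call_with_reauth` is a hypothetical name.

```bash theme={null}
# Hypothetical helper: call_with_reauth <catalog-entry> <subcommand> [args...]
call_with_reauth() {
  local name="$1" err rc=0
  shift
  err=$(mktemp) || return
  mcpdo --conn "$name" "$@" 2>"$err" || rc=$?
  # Assumption: the stderr envelope contains "auth_required" in quotes.
  if [ "$rc" -ne 0 ] && grep -q '"auth_required"' "$err"; then
    rc=0
    # Reconnect once (its output goes to stderr), then retry once.
    { mcpdo connect "$name" >&2 && mcpdo --conn "$name" "$@"; } || rc=$?
  else
    cat "$err" >&2   # pass any other diagnostics through
  fi
  rm -f "$err"
  return "$rc"
}
```

If the reconnect needs a browser sign-in that nobody has completed yet, the retry may still fail; see [Authorization](#authorization).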

A connection runs **one call at a time**. Commands against it from other shells queue behind the call in flight, and while a call is parked on an [elicitation](#elicitation), new calls on that connection are refused until it is answered. A long call does not block other connections.
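
Parallelism therefore comes from using several connections, not from sending several calls to one. A minimal sketch, assuming the named connections are already open; `list_tools_in_parallel` and the output file layout are hypothetical.

```bash theme={null}
# Hypothetical helper: list_tools_in_parallel <out-dir> <connection>...
# Assumption: every named connection is already open.
list_tools_in_parallel() {
  local out_dir="$1" name pid pids="" rc=0
  shift
  for name in "$@"; do
    # One background job per connection, each writing its own file.
    mcpdo "@$name" tools/list --format json >"$out_dir/$name.json" &
    pids="$pids $!"
  done
  # Wait for every job and report failure if any of them failed.
  for pid in $pids; do
    wait "$pid" || rc=1
  done
  return "$rc"
}
```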

`tools/call --load` load-tests a tool over the connection. See [Load testing](#load-testing).

## Tasks

On a legacy connection, a plain `tools/call` refuses a tool that requires task support; add `--task` to make a task-augmented call. The flag applies to legacy servers only: on a modern connection the server decides per request whether to return a task, and `--task` changes nothing on the wire. The call still **blocks** until the task finishes, then prints the final result:

```bash theme={null}
mcpdo @my-server tools/call --task start_job size:=large   # task-augmented call on a legacy connection
```

If the task reaches `input_required`, its question is handled like any other [elicitation](#elicitation).

## Events

The [Events extension](/extensions/events/overview) (`io.modelcontextprotocol/events`) is defined only for the 2026-07-28 protocol and later, so connect with `--era modern` (or a catalog entry with `protocolEra: "modern"`). Against a legacy connection, or a server that doesn't advertise the extension, every `events/*` command fails with `events_unsupported` without sending anything.

```bash theme={null}
mcpdo @my-server events/list                                       # event types, every page
mcpdo @my-server events/poll deploy.completed region:=us-west1 --cursor cur_3
mcpdo @my-server events/stream incident.created                    # push; Ctrl+C to stop
```

* `events/list` reports, under `excluded`, any type left out for an invalid `x-mcp-header` annotation.
* `events/poll <name> [key:=value…]` (or `--event-name` / `--event-arg`) is **one** poll. It prints the occurrences and the `cursor` to pass back with `--cursor` next time; without `--cursor` it starts from now.
* `events/stream <name> [key:=value…]` opens a push subscription on the connection and writes one line per message (`subscribed`, `active`, `event`, `gap`, `error`, `reconnect`) until Ctrl+C. Each `event` line says whether its payload matched the type's schema (`valid`, `invalid` with a `payloadError`, or `unchecked`). When the server ends the subscription, the last line is `terminated`, with the reason, and the command exits, so a script reading to EOF sees the end. `--cursor` resumes the stream from a position.

Reconnecting from the last cursor, de-duplication by `eventId`, and payload validation come from the same subscription engine the TUI and web client use. Payloads are untrusted and printed only as JSON.
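
Since `events/poll` is a single poll, a scheduled job has to carry the cursor between runs itself. This sketch keeps it in a file. It reads the result's `cursor` from the JSON output with `jq`; `poll_once` and the state file are hypothetical.

```bash theme={null}
# Hypothetical helper: poll_once <connection> <event-name> <state-file>
poll_once() {
  local name="$1" event="$2" state="$3" out cursor
  if [ -s "$state" ]; then
    out=$(mcpdo "@$name" events/poll "$event" --cursor "$(cat "$state")" --format json) || return
  else
    # No saved cursor yet: start from now.
    out=$(mcpdo "@$name" events/poll "$event" --format json) || return
  fi
  printf '%s\n' "$out"
  # Read only the result's own "cursor", so a "cursor" key nested
  # inside an untrusted payload does not match.
  cursor=$(printf '%s\n' "$out" | jq -r '.cursor // empty')
  if [ -n "$cursor" ]; then
    printf '%s\n' "$cursor" >"$state"
  fi
}

# Usage:
#   poll_once my-server deploy.completed ./deploy.cursor
```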

## Load testing

`tools/call --load` is the one-shot CLI's load mode, run against an open connection, with the same flags, defaults, thresholds and summary fields.

```bash theme={null}
# 20 calls in flight for 30 seconds
mcpdo @my-server tools/call search query:=mcp --load --load-concurrency 20 --load-duration 30
```

The run happens inside the daemon, so later commands on the same connection wait for it. Ctrl+C cancels the in-flight calls and prints no summary. [Load testing](/docs/2026-07-28/tools/inspector/load-testing#on-an-mcpdo-connection) covers how a run behaves on a daemon connection, and the rest of that page covers every flag and field.

## Output

| Flag | Output |
| - | - |
| `--format text` (default) | Human-readable, with ANSI styling on a TTY unless `--plain` or `NO_COLOR` is set. |
| `--format json` | The pretty-printed payload, with no `{ result }` envelope. For scripts and agents. |

The global flags are `--format`, `--plain`, `--connection` / `--conn`, `--catalog` / `--config`, and `--stored-auth-only`. They may go before or after the subcommand, but before any `--`. The `@name` shorthand must come before the subcommand.

Server-controlled text is terminal-safe. In human-readable output (results, elicitation prompts, daemon errors), control characters are replaced with visible stand-ins (ESC shows as `␛`). `--format json` escapes them as `\uXXXX`, so a server can't rewrite your terminal and the parsed values are unchanged.

On failure, `mcpdo` writes the same single-line JSON error envelope to stderr, with the same exit codes and `code` names, as the [one-shot CLI](/docs/2026-07-28/tools/inspector/cli#exit-codes-and-error-envelopes).
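
A script can branch on that `code`. The sketch below assumes the envelope has one string field named `code` and that the error names used on this page appear there; `run_or_explain` and the hint text are hypothetical.

```bash theme={null}
# Hypothetical helper: run_or_explain <mcpdo args...>
run_or_explain() {
  local err code rc=0
  err=$(mktemp) || return
  mcpdo "$@" 2>"$err" || rc=$?
  cat "$err" >&2   # keep the original stderr visible
  if [ "$rc" -ne 0 ]; then
    # Assumption: the envelope carries a single string field named "code".
    code=$(sed -n 's/.*"code": *"\([^"]*\)".*/\1/p' "$err")
    case $code in
      auth_required)           echo 'hint: run mcpdo connect again' >&2 ;;
      events_unsupported)      echo 'hint: connect with --era modern' >&2 ;;
      daemon_version_mismatch) echo 'hint: run mcpdo daemon stop' >&2 ;;
    esac
  fi
  rm -f "$err"
  return "$rc"
}
```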

## Authorization

`mcpdo` shares `oauth.json` and the secret store with the other Inspector clients, so a server you have already authorized elsewhere connects without a prompt. OAuth runs at **connect time**. Mid-session step-up is handled by the one-shot CLI, not by `mcpdo`.

| Command | Effect |
| - | - |
| `mcpdo connect <name> --relogin` (`-r`) | Clear this server's stored tokens before connecting (HTTP/SSE only), so it signs in fresh if the server requires auth. |
| `mcpdo disconnect <name> --clear-auth` (`-c`) | Close the connection **and** clear its stored tokens, so the next `connect` signs in fresh. |
| `mcpdo connect <name> --oauth-debug` | Print each OAuth step to stderr in the CLI's [`[oauth]` trace format](/docs/2026-07-28/tools/inspector/cli#authorization-in-scripts), with tokens, codes and secrets redacted. The sign-in then runs in the foreground before the daemon dials, so it blocks even without a TTY. It traces `connect` only, not a refresh the daemon makes later. |
| `mcpdo connect <name> --dpop` | Sender-constrain the server's tokens with [DPoP](https://datatracker.ietf.org/doc/html/rfc9449) for this connection. A catalog entry's `oauth.dpop: true` already does this; the flag is the only way to set it for an ad-hoc target. It applies under enterprise-managed authorization too. |
| `mcpdo auth/show <url-or-name>` | Summarize a stored access token without printing it: for a JWT, its decoded claims (issuer, audience, subject, client, scopes, issued-at and expiry relative to now; the signature is **not** verified), and for an opaque token, the `scope` and `expires_in` from the token response. |
| `mcpdo auth/list` | Stored credentials, each annotated with the catalog or connection names it is "known as", and `● live` when an open connection holds it. |
| `mcpdo auth/clear <url-or-name>` | Clear one stored credential, by store URL or friendly name. `--all --yes` clears every one. |
| `mcpdo auth/ema-login` / `auth/ema-status` / `auth/ema-logout` | Enterprise-managed authorization (EMA): sign in to the identity provider (IdP) once, then connect to EMA servers silently. `mcpdo connect <name> --ema` treats a catalog entry as enterprise-managed for that connect, overriding its `oauth.enterpriseManaged`. It needs the entry's OAuth client ID and secret, so it cannot be used with an ad-hoc target. |

When a browser sign-in is needed and neither stdin nor stderr is a TTY (and `MCP_AUTO_OPEN_ENABLED` is not forced on), `connect` exits `0` immediately with `pendingAuth: true` and an `authUrl`. Relay that URL to whoever will sign in. Once they do, no extra step is needed: the next real command against the connection completes it, and `connections/list` reports `pendingAuthSignedIn` in the meantime. Don't reconnect to fix a pending sign-in.
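
Because the exit code is `0` in both cases, a script has to read the output to tell a pending sign-in from a finished connect. A minimal sketch, assuming `--format json` prints `pendingAuth` and `authUrl` as plain fields; `connect_or_relay` and its messages are hypothetical.

```bash theme={null}
# Hypothetical helper: connect_or_relay <catalog-entry>
connect_or_relay() {
  local out url
  out=$(mcpdo connect "$1" --format json) || return
  # Assumption: pendingAuth and authUrl appear as fields in the JSON output.
  if printf '%s\n' "$out" | grep -q '"pendingAuth": *true'; then
    url=$(printf '%s\n' "$out" | sed -n 's/.*"authUrl": *"\([^"]*\)".*/\1/p')
    # Hand the URL to a person; do not call connect again.
    printf 'Sign in at: %s\n' "$url"
  else
    printf 'Connected: %s\n' "$1"
  fi
}
```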

On a host with no OS keychain, `mcpdo` stores tokens in the shared `secrets.json` file rather than in memory, because its commands and the daemon are separate processes. That file is plaintext unless you supply a key; see [Where secrets are stored](/docs/2026-07-28/tools/inspector/configuration#where-secrets-are-stored).

## Elicitation

When a server asks a question mid-call (a legacy `elicitation/create`, a modern multi round-trip request (MRTR) round, or a task that reaches `input_required`):

* **On an interactive TTY**, `mcpdo` prompts inline. Form mode renders one prompt per field with a review step. URL mode prints the URL and waits for you to confirm you finished.
* **From a script or agent** (`--format json`, or no TTY), the command returns `elicitationPending` with an `elicitationId`, and the call stays **parked** on the daemon. Answer it from any shell:

```bash theme={null}
mcpdo elicitation/respond <elicitationId> approved:=true   # form fields as key:=value or JSON
mcpdo elicitation/respond <elicitationId> --done           # URL mode: I finished
mcpdo elicitation/respond <elicitationId> --decline        # form mode only
mcpdo elicitation/respond <elicitationId> --cancel         # either mode
```

A connection holds one parked elicitation at a time, and other calls on that connection are refused until it is answered. An unanswered elicitation is cancelled after 10 minutes. URL mode is never auto-accepted. To keep a server from asking at all, connect with `--elicit off`; `--elicit url`, `form` or `both` (the default) chooses which modes are advertised.
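
An unattended job with nobody to answer may prefer to cancel right away instead of leaving the connection blocked until the timeout. This sketch assumes `elicitationPending` and a string `elicitationId` field appear in the JSON on stdout; `call_unattended` and its exit code `1` are hypothetical choices.

```bash theme={null}
# Hypothetical helper: call_unattended <connection> <tool> [args...]
call_unattended() {
  local name="$1" out id rc=0
  shift
  out=$(mcpdo "@$name" tools/call "$@" --format json) || rc=$?
  printf '%s\n' "$out"
  case $out in
    *elicitationPending*)
      # Assumption: elicitationId is a string field in the output.
      id=$(printf '%s\n' "$out" | sed -n 's/.*"elicitationId": *"\([^"]*\)".*/\1/p' | head -n 1)
      if [ -n "$id" ]; then
        # --cancel works for both form and URL mode.
        mcpdo elicitation/respond "$id" --cancel >&2
        return 1
      fi
      ;;
  esac
  return "$rc"
}
```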

## Protocol eras

`mcpdo` negotiates the same [protocol eras](/docs/2026-07-28/tools/inspector/protocol-eras) as the other clients. `connect --era legacy|auto|modern` overrides a catalog entry's `protocolEra`, and is the only way to set it for an ad-hoc target. `connections/list` tags each connection `[legacy]` or `[modern]`, and `connections/show <name>` gives the negotiated version, server info, capabilities, and the supported-versions list when the server was probed.
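
To see what an unfamiliar server negotiates, one approach is a short-lived connection in `auto` mode. This is a sketch; `probe_era` and the connection name `probe` are hypothetical.

```bash theme={null}
# Hypothetical helper: probe_era <url>
probe_era() {
  local rc=0
  mcpdo connect @probe "$1" --era auto >&2 || return
  # Only the connection details go to stdout.
  mcpdo connections/show probe --format json || rc=$?
  mcpdo disconnect probe >&2
  return "$rc"
}

# Usage:
#   probe_era https://example.com/mcp
```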

## The daemon

| Command | Effect |
| - | - |
| `mcpdo daemon status` | Whether a daemon is running, and its connections and idle countdown. |
| `mcpdo daemon stop` | Close every connection and stop the daemon. |
| `eval "$(mcpdo private)"` | Give this shell its own daemon and connections. |

By default every shell you run `mcpdo` from shares one daemon, so a connection opened in one terminal is usable in another. `mcpdo private` exports `MCP_INSPECTOR_DAEMON_DIR` and `MCP_INSPECTOR_DAEMON_TOKEN` so the current shell gets a separate daemon. That keeps connections apart; it is not a security boundary against other processes running as you.
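
A job that should not touch your shared connections can scope a private daemon to a subshell and stop it on exit. A minimal sketch, with `list_tools_privately` as a hypothetical name:

```bash theme={null}
# Hypothetical helper: list_tools_privately <catalog-entry>
# The parenthesized body is a subshell, so the exports do not leak out.
list_tools_privately() (
  # Bail out before setting the trap, so a failure here cannot
  # end up stopping the shared daemon.
  exports=$(mcpdo private) || exit
  eval "$exports"
  trap 'mcpdo daemon stop' EXIT
  mcpdo connect "$1" && mcpdo "@$1" tools/list
)
```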

The daemon exits about a minute after its last connection closes. Before sending anything, `mcpdo` requires the daemon to prove it holds the daemon token, so an impostor listening on the daemon's socket or pipe receives nothing.

`mcpdo` also compares releases: a daemon from another release of the package is refused with `daemon_version_mismatch`. After upgrading, run `mcpdo daemon stop`, and the next command starts a fresh daemon. A daemon from a release that predates the token check fails that check with `daemon_unverified`, and `mcpdo daemon stop` can't reach it either; end it with `pkill mcpdod` (Task Manager on Windows).

## Isolating untrusted stdio servers

The daemon's token controls who can **command** the daemon, not what a server can **do**. A stdio server runs with your full user privileges. To contain one you don't fully trust, make the stdio command a container:

```bash theme={null}
mcpdo connect @sandboxed -- docker run -i --rm --network none -v "$PWD:/work:ro" <server-image>
```

Without `@sandboxed`, the connection would be named `docker`.

Adjust the network and mount flags to what the server needs. HTTP and SSE servers run no local code, so they need no process isolation.

## Environment variables

`mcpdo` reads the same catalog, storage and secret-store variables as the other clients (see [Environment variables](/docs/2026-07-28/tools/inspector/configuration#environment-variables)), plus these:

| Variable | Effect |
| - | - |
| `MCP_INSPECTOR_DAEMON_DIR` | Directory holding the daemon's socket, lock, token and log. Defaults to `MCP_STORAGE_DIR` when set, else `~/.mcp-inspector`. Set by `mcpdo private`. |
| `MCP_INSPECTOR_DAEMON_TOKEN` | IPC token presented to a running daemon, or used to start one. When unset, the `mcpdo` command that starts the daemon generates one, and the daemon publishes it to `mcpdod.token`. Set by `mcpdo private`. |
| `MCP_ALLOW_DEFAULT_CONNECTION` | `1` lets a command without `@name` / `--connection` use the most recently used connection even when stdin is not a TTY. |

## Using mcpdo from a coding agent

The package ships an agent skill that teaches an agent to drive `mcpdo`. With it, the connections `mcpdo` holds extend the agent's toolset, and the agent knows to relay sign-in URLs and answer parked elicitations.

* `mcpdo agent-help` prints the guide.
* `mcpdo agent-help --skill-path` prints the path of the installable skill file.
* `mcpdo agent-help --instructions` prints a block to append to a project's `CLAUDE.md` or `AGENTS.md`.

The skill can also be installed with `npx skills add modelcontextprotocol/inspector --skill mcpdo`.
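
To append the instructions from a setup script without duplicating them on each run, a rough guard is enough. This sketch assumes the printed block mentions `mcpdo` and that the file otherwise does not; `add_mcpdo_instructions` is a hypothetical name.

```bash theme={null}
# Hypothetical helper: add_mcpdo_instructions [file]
add_mcpdo_instructions() {
  local file="${1:-AGENTS.md}" block
  # Assumption: any mention of mcpdo means the block is already present.
  if [ -f "$file" ] && grep -q 'mcpdo' "$file"; then
    return 0
  fi
  block=$(mcpdo agent-help --instructions) || return
  printf '\n%s\n' "$block" >>"$file"
}
```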