# Protocol eras
Source: https://modelcontextprotocol.io/docs/2026-07-28/tools/inspector/protocol-eras

How the Inspector negotiates legacy vs. modern MCP, and how each feature behaves in each protocol era

The 2026-07-28 revision of MCP made substantial changes to the protocol. The Inspector therefore treats **protocol era** (legacy or modern, meaning before or as of that revision) as a first-class, per-server setting, orthogonal to the transport: the same HTTP URL can be inspected as a legacy server or as a modern one. Several tabs render meaningfully different UI and traffic depending on which era is in effect.

## The `Protocol Era` setting

Each server carries a `protocolEra` of `legacy`, `auto`, or `modern`. In the web client it lives in **Server Settings**; in a catalog or config file it is the `protocolEra` field; the CLI and TUI read it from that same file, and their `--protocol-era <legacy|auto|modern>` flag overrides it for a single run.

| Era | What the Inspector does at connect |
| - | - |
| `legacy` | **The default.** Plain `initialize`, no probing at all. |
| `auto` | Probe `server/discover` first, and fall back to `initialize` on any non-modern outcome. |
| `modern` | Pin exactly `2026-07-28`. No fallback, so connecting to a non-modern server fails loudly. |
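
The precedence rule and the three connect behaviors can be sketched as follows. This is a minimal illustration, not the Inspector's source. The helpers `resolve_era`, `connect`, and the `send` and `is_modern_result` callables are hypothetical.

```python
from typing import Callable, Optional

MODERN_VERSION = "2026-07-28"
ERAS = ("legacy", "auto", "modern")

# Hypothetical transport: sends one method and returns its result,
# or raises on an error response or a timeout.
Send = Callable[[str], dict]


def resolve_era(server: dict, flag: Optional[str] = None) -> str:
    """The --protocol-era flag wins over the file; the default is legacy."""
    era = flag or server.get("protocolEra", "legacy")
    if era not in ERAS:
        raise ValueError(f"unknown protocolEra: {era!r}")
    return era


def connect(
    era: str,
    send: Send,
    is_modern_result: Callable[[dict], bool],  # hypothetical: supplied by the caller
) -> str:
    """Run the handshake for the configured era and return the negotiated era."""
    if era == "legacy":
        send("initialize")  # no probing at all
        return "legacy"

    try:
        discovered = send("server/discover")
        is_modern = is_modern_result(discovered)
    except Exception:
        if era == "modern":
            raise  # pinned: surface the failure instead of falling back
        is_modern = False

    if is_modern:
        return "modern"
    if era == "modern":
        raise ConnectionError(f"server does not support {MODERN_VERSION}")
    send("initialize")  # auto: fall back on any non-modern outcome
    return "legacy"
```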

> [!NOTE]
>
> **Why `legacy` is the default, and not `auto`.** A debugging tool must not
> auto-probe. A `server/discover` probe stalls against silent legacy stdio
> servers, and it pollutes the recorded transcript you came here to read. Opting
> into `auto` or `modern` is a deliberate act, so what you see in the Protocol
> tab is what your server would have seen from a client behaving the way you
> configured.

Once connected, the negotiated era is shown as a badge on the **Protocol** tab's Messages header and in **Connection Info**. On a modern connection, `server/discover` also supplies `capabilities` (including `extensions`), `instructions`, and the list of `supportedVersions`. The server's name and version arrive in the result `_meta` under `io.modelcontextprotocol/serverInfo`.
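
A short sketch shows where each of those fields sits in a `server/discover` result. The helper `summarize_discover` and the sample values are hypothetical, and the sketch assumes that `extensions` is an object keyed by extension identifier and that the server info carries `name` and `version` keys.

```python
SERVER_INFO_KEY = "io.modelcontextprotocol/serverInfo"


def summarize_discover(result: dict) -> dict:
    """Collect the connection details from a server/discover result."""
    # Name and version live under _meta, not at the top level.
    info = result.get("_meta", {}).get(SERVER_INFO_KEY, {})
    # Assumption: extensions is an object keyed by extension identifier.
    extensions = result.get("capabilities", {}).get("extensions", {})
    return {
        "name": info.get("name"),
        "version": info.get("version"),
        "supportedVersions": result.get("supportedVersions", []),
        "extensions": sorted(extensions),
        "instructions": result.get("instructions"),
    }


# Hypothetical result, for illustration only.
sample = {
    "supportedVersions": ["2026-07-28"],
    "capabilities": {"extensions": {"io.modelcontextprotocol/tasks": {}}},
    "_meta": {SERVER_INFO_KEY: {"name": "demo-server", "version": "1.0.0"}},
}
print(summarize_discover(sample))
```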

![](https://mintcdn.com/mcp/gk28X8wi_tbRYzej/images/inspector/settings-protocol-era.png?fit=max\&auto=format\&n=gk28X8wi_tbRYzej\&q=85\&s=34566c45f97c8af0e2c0d9ee0493b572)

Server Settings: the Protocol Era selector, with all three choices.

## Reproducing each era locally

Every section below ends with a **Reproduce with ...** pointer to a JSON config for one of the **composable test servers** shipped in the Inspector repository. Clone the repo and build the test servers:

```bash
# Clone and build the Inspector
git clone https://github.com/modelcontextprotocol/inspector
cd inspector && npm install && npm run build
# Build the test servers, then return to the repo root
cd clients/web && npm run test-servers:build && cd ../..
```

Then, from the repo root, start a server from the config a section names:

```bash
# Replace <name> with the config's base name, such as logging-modern-http
node test-servers/build/server-composable.js --config test-servers/configs/<name>.json
```

The server prints its URL on stderr. If the config's port is already in use, it binds the next free port, so use the printed URL rather than assuming the port. Add that URL as a server in the Inspector, with the Protocol Era the section names.
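
If you script the launch, read the URL from stderr rather than hard-coding a port. The sketch below is one way to do that. The helpers `first_url` and `start_test_server` are hypothetical.

```python
import re
import subprocess
import sys
import threading
from typing import Iterable, Optional, Tuple

URL_PATTERN = re.compile(r"https?://\S+")


def first_url(lines: Iterable[str]) -> Optional[str]:
    """Return the first URL found, consuming lines only up to that point."""
    for line in lines:
        match = URL_PATTERN.search(line)
        if match:
            return match.group(0)
    return None


def start_test_server(name: str) -> Tuple[subprocess.Popen, str]:
    """Start a test server from the repo root and return it with its URL."""
    proc = subprocess.Popen(
        [
            "node",
            "test-servers/build/server-composable.js",
            "--config",
            f"test-servers/configs/{name}.json",
        ],
        stderr=subprocess.PIPE,
        text=True,
    )
    url = first_url(proc.stderr)
    if url is None:
        raise RuntimeError(f"server exited with status {proc.wait()} and no URL")

    def forward_stderr() -> None:
        # Keep draining the pipe so the server never blocks on a full buffer.
        for line in proc.stderr:
            sys.stderr.write(line)

    threading.Thread(target=forward_stderr, daemon=True).start()
    return proc, url
```

For example, `start_test_server("logging-modern-http")` would return the running process and the URL to add in the Inspector.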

***

## Logging

> **Legacy**
>
> Logging is **session-scoped**. The client sends `logging/setLevel` once, and the server emits `notifications/message` at or above that level for the rest of the session.
>
> The **Logs** tab shows a **Set Active Level** selector plus a **Set** button. Choose a level, click Set, and subsequent server logs stream into the panel.
>
> Reproduce with `test-servers/configs/logging-legacy-http.json`.

> **Modern**
>
> `logging/setLevel` is **gone**. Instead the client opts in **per request**, by stamping `_meta["io.modelcontextprotocol/logLevel"]` on each outgoing request. A server MUST NOT emit `notifications/message` for a request that did not opt in.
>
> The **Logs** tab therefore shows a **Log Level per Request** control instead. Pick a level and every subsequent request carries the stamp, visible in the Network tab's request body. Logs emitted while handling a request ride that request's SSE response stream.
>
> Set the control to **Off** and the `logLevel` key is omitted entirely, so the same tool call produces no logs at all. That silence is correct behavior, not a bug.
>
> The per-server default is `debug` (opted in at the most verbose level, since the Inspector is a debugging tool); set `modernLogLevel: "off"` on a server to opt back out by default.
>
> Reproduce with `test-servers/configs/logging-modern-http.json`.

![](https://mintcdn.com/mcp/gk28X8wi_tbRYzej/images/inspector/logs-legacy.png?fit=max\&auto=format\&n=gk28X8wi_tbRYzej\&q=85\&s=ec5fddd86d1fe7ecc1ef83549798f33e)

Legacy: the Logs tab offers a session-scoped Set Active Level control, and a log arrives after calling send_notification.

![](https://mintcdn.com/mcp/gk28X8wi_tbRYzej/images/inspector/logs-modern.png?fit=max\&auto=format\&n=gk28X8wi_tbRYzej\&q=85\&s=85a1d7118a1e693930aefab8ca6b21a3)

Modern: the same tab instead offers Log Level per Request. The level is stamped on every outgoing request, and the log rides that request's stream.
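
The modern per-request opt-in can be sketched from both sides: the client stamps the request, and the server checks the stamp before emitting. The helpers `stamp` and `may_emit` are hypothetical. The sketch assumes that `_meta` sits under `params` and that the legacy "at or above that level" rule also applies per request, using the eight syslog severities MCP logging is based on.

```python
import copy

LOG_LEVEL_KEY = "io.modelcontextprotocol/logLevel"
# Syslog severities, least to most severe.
LEVELS = ["debug", "info", "notice", "warning",
          "error", "critical", "alert", "emergency"]


def stamp(request: dict, level: str) -> dict:
    """Client side: return a copy of the request opted in at `level`."""
    stamped = copy.deepcopy(request)
    if level != "off":  # "off" omits the key entirely
        # Assumption: request metadata lives in params._meta.
        meta = stamped.setdefault("params", {}).setdefault("_meta", {})
        meta[LOG_LEVEL_KEY] = level
    return stamped


def may_emit(request: dict, message_level: str) -> bool:
    """Server side: decide whether a log may ride this request's stream."""
    wanted = request.get("params", {}).get("_meta", {}).get(LOG_LEVEL_KEY)
    if wanted is None:
        return False  # no opt-in, so no notifications/message
    # Assumption: same "at or above" threshold as legacy logging.
    return LEVELS.index(message_level) >= LEVELS.index(wanted)


call = {"jsonrpc": "2.0", "id": 1, "method": "tools/call",
        "params": {"name": "send_notification"}}
print(may_emit(stamp(call, "debug"), "info"))    # True
print(may_emit(stamp(call, "warning"), "info"))  # False
print(may_emit(stamp(call, "off"), "error"))     # False
```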

***

## Resource subscriptions

> **Legacy**
>
> Clicking **Subscribe** on a resource sends `resources/subscribe`. The Subscriptions section lists the URI with no stream chrome. When the resource changes, the server emits `notifications/resources/updated` and the subscribed tile's last-updated time is stamped.
>
> Reproduce with `test-servers/configs/subscriptions-legacy-http.json`, which also serves an `update_resource` tool so you can drive the notification round-trip yourself.

> **Modern**
>
> The same **Subscribe** button instead sends **`subscriptions/listen`**, with a filter carrying `resourceSubscriptions` plus whichever `*ListChanged` opt-ins apply (such as `resourcesListChanged`). The subscription is confirmed when the server sends `notifications/subscriptions/acknowledged`.
>
> Because the subscription is now a long-lived stream rather than a session flag, the Subscriptions section grows a **stream-status badge** in its header that moves from `Connecting...` to `Listening`. If the stream drops, the badge shows `Reconnecting...` while the Inspector re-sends `subscriptions/listen`. It shows `Stream ended` once the stream closes for good. It shows `Not acknowledged` when the server answers the listen with a plain result and never sends the acknowledgement; the Inspector does not retry in that case.
>
> Reproduce with `test-servers/configs/subscriptions-modern-http.json`. To see the `Not acknowledged` state, use `test-servers/configs/subscriptions-never-acknowledged-http.json`. That server acknowledges your first subscription, then refuses every later listen, so subscribing to a second resource trips the badge.

![](https://mintcdn.com/mcp/gk28X8wi_tbRYzej/images/inspector/resources-subscriptions-modern.png?fit=max\&auto=format\&n=gk28X8wi_tbRYzej\&q=85\&s=5ca4c64c6783eb210fe54248f03de144)

A modern subscription: the Subscriptions section carries a LISTENING stream-status badge that a legacy subscription has no need for.
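
The badge behaves like a small state machine, sketched below for a single subscription stream. The badge labels come from the UI; the event names and both helpers are hypothetical.

```python
# Hypothetical event names:
#   acknowledged  -> notifications/subscriptions/acknowledged arrived
#   plain_result  -> the listen was answered without an acknowledgement
#   dropped       -> the stream broke unexpectedly
#   closed        -> the stream closed for good
TRANSITIONS = {
    ("Connecting...", "acknowledged"): "Listening",
    ("Connecting...", "plain_result"): "Not acknowledged",
    ("Listening", "dropped"): "Reconnecting...",
    ("Reconnecting...", "acknowledged"): "Listening",
    ("Reconnecting...", "plain_result"): "Not acknowledged",
}
TERMINAL = {"Not acknowledged", "Stream ended"}


def next_badge(badge: str, event: str) -> str:
    """Return the badge label after `event`; unlisted pairs change nothing."""
    if badge in TERMINAL:
        return badge  # not retried, or closed for good
    if event == "closed":
        return "Stream ended"
    return TRANSITIONS.get((badge, event), badge)


def should_resend_listen(badge: str) -> bool:
    """After a dropped stream, subscriptions/listen is re-sent."""
    return badge == "Reconnecting..."
```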

***

## Tasks

Tasks change the most between protocol eras, including *what makes the Tasks tab appear at all*.

> **Legacy**
>
> The **Tasks** tab appears when the server advertises `capabilities.tasks`. Run a tool with **Run as task** enabled and the tab lists it, populated by `tasks/list` and polled with `tasks/get`. The completed payload is fetched with a **blocking `tasks/result`**, and **Cancel** sends `tasks/cancel`.
>
> Reproduce with `test-servers/configs/tasks-legacy-http.json`.

> **Modern**
>
> Tasks are an **extension** (`io.modelcontextprotocol/tasks`, [SEP-2663](/seps/2663-tasks-extension)), so the tab is gated on the server *advertising that extension* rather than on `capabilities.tasks`.
>
> There is no **Run as task** control on a modern connection. Task creation is server-directed, so the server decides per request whether `tools/call` returns a `CreateTaskResult` (`resultType: "task"`, visible in the Protocol and Network tabs). The Inspector polls **`tasks/get`** only; there is no `tasks/list`, so **Refresh** re-polls the handles the client already knows about. A completed task **inlines its result**, with no blocking `tasks/result` call.
>
> A task that needs more information moves to `input_required` and surfaces an embedded [elicitation](/specification/2026-07-28/client/elicitation) in the pending-request modal (the dialog the web client opens whenever a request is waiting on you). Answering it sends **`tasks/update`** carrying the `inputResponses`, and the next poll completes.
>
> Reproduce with `test-servers/configs/tasks-modern-http.json` (tools `modern_task` and `modern_input_task`).

![](https://mintcdn.com/mcp/gk28X8wi_tbRYzej/images/inspector/tasks-legacy.png?fit=max\&auto=format\&n=gk28X8wi_tbRYzej\&q=85\&s=777729bfc1b58b359808c8120d9597d3)

Legacy: the Tasks tab is populated from tasks/list, and the payload is fetched with a blocking tasks/result.

![](https://mintcdn.com/mcp/gk28X8wi_tbRYzej/images/inspector/tasks-modern.png?fit=max\&auto=format\&n=gk28X8wi_tbRYzej\&q=85\&s=8e90d128528463fd672537c79db2e1fe)

Modern: the client polls tasks/get on handles it already holds, and the completed task inlines its result; note resultType: complete in the full task object.
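
The modern polling flow can be sketched as one loop over `tasks/get`, with `tasks/update` as the only other call. The function `poll_task` and its `send` and `answer` callables are hypothetical. The `taskId`, `status`, and `inputRequests` fields and the `working` status are assumptions about the task object's shape; check SEP-2663 for the exact schema.

```python
import time
from typing import Callable


def poll_task(
    send: Callable[[str, dict], dict],  # hypothetical: (method, params) -> result
    task_id: str,
    answer: Callable[[dict], dict],     # hypothetical: stands in for the modal
    interval: float = 1.0,
) -> dict:
    """Poll a known handle until it leaves the working and input states."""
    answered = set()
    while True:
        # Assumption: field names taskId, status, and inputRequests.
        task = send("tasks/get", {"taskId": task_id})
        if task["status"] == "input_required":
            # Skip requests already answered, in case the server has not
            # processed the previous update by the time of this poll.
            pending = {key: req
                       for key, req in task.get("inputRequests", {}).items()
                       if key not in answered}
            if pending:
                responses = {key: answer(req) for key, req in pending.items()}
                send("tasks/update",
                     {"taskId": task_id, "inputResponses": responses})
                answered.update(pending)
        elif task["status"] != "working":
            return task  # the result is inlined; no tasks/result call
        time.sleep(interval)
```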

***

## Events

The [Events extension](/extensions/events/overview) (`io.modelcontextprotocol/events`, SEP-3415) exists only in the modern era. On a modern connection to a server that advertises it, the web client shows an **Events** tab for listing event types and subscribing by poll, push, or webhook. The TUI has an Events pane, and the CLI and mcpdo offer the `events/*` methods. On a legacy connection the Inspector sends no `events/*` request and shows no Events tab, even when the server declares the extension in `initialize`.

Reproduce with `test-servers/configs/events-modern-http.json`. To confirm the legacy behavior, use `test-servers/configs/events-legacy-http.json`, a legacy server that (non-conformantly) advertises Events: its `get_event_stats` tool reports `legacyRequests: 0`.
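
The gate needs both conditions, the era and the advertisement. A minimal sketch follows; `events_enabled` is a hypothetical helper, and it assumes `capabilities.extensions` is an object keyed by extension identifier.

```python
EVENTS_EXTENSION = "io.modelcontextprotocol/events"


def events_enabled(era: str, capabilities: dict) -> bool:
    """True when the Events tab shows and events/* requests may be sent."""
    if era != "modern":
        return False  # a legacy advertisement is ignored
    # Assumption: extensions is an object keyed by extension identifier.
    return EVENTS_EXTENSION in capabilities.get("extensions", {})


advertised = {"extensions": {EVENTS_EXTENSION: {}}}
print(events_enabled("modern", advertised))  # True
print(events_enabled("legacy", advertised))  # False
```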

***

## Multi-round tool results (MRTR)

In the modern era a tool can return `input_required` instead of a final result, embedding an [elicitation](/specification/2026-07-28/client/elicitation), a [sampling](/specification/2026-07-28/client/sampling) request, or a [`roots/list`](/specification/2026-07-28/client/roots) request. The client answers that embedded request and retries the `tools/call` under a fresh JSON-RPC id until the call reaches `complete`.

The Inspector drives MRTR **manually**, so each round that needs your input pauses at the **pending-request modal**, tagged `input_required`, until you answer. The Protocol tab groups the whole exchange as one MRTR conversation rather than as unrelated calls.

`test-servers/configs/mrtr-showcase-http.json` bundles every shape in one modern server:

| Tool | What it exercises |
| - | - |
| `mrtr_confirm` | A single elicitation round. |
| `mrtr_two_step` | Two elicitation rounds, threaded through `requestState`. |
| `mrtr_sample` | An embedded sampling request, routed to the Sampling panel. |
| `mrtr_roots` | An embedded `roots/list`, answered silently from configured roots (no modal). |
| `mrtr_edge` | An `inputRequests`-only round, then a `requestState`-only round. |
| `mrtr_empty` | One elicitation round, then completes with an empty result (no `content`, no `structuredContent`). |
| `mrtr_loop` | Never completes, so the client stops at its `MRTR_MAX_ROUNDS` limit. |
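
One retry loop covers every shape in the table. The sketch below is an illustration rather than the Inspector's driver. The function `call_tool`, its `send` and `answer` callables, and its `max_rounds` limit are hypothetical. `inputRequests` is a keyed object, and `inputResponses` and `requestState` travel in the retry's `params`.

```python
import itertools
from typing import Callable

_ids = itertools.count(1)  # shared counter, so every round gets a fresh id


def call_tool(
    send: Callable[[dict], dict],    # hypothetical: request -> result
    name: str,
    arguments: dict,
    answer: Callable[[dict], dict],  # hypothetical: modal, sampling, or roots
    max_rounds: int,                 # hypothetical: round limit set by the caller
) -> dict:
    """Retry tools/call until it stops asking for input or the limit trips."""
    carry = {}
    for _ in range(max_rounds):
        result = send({
            "jsonrpc": "2.0",
            "id": next(_ids),
            "method": "tools/call",
            # Answers and state are sent inside params.
            "params": {"name": name, "arguments": arguments, **carry},
        })
        if result.get("resultType") != "input_required":
            return result
        # Rebuild per round: either field may be absent (see mrtr_edge).
        carry = {}
        if "inputRequests" in result:
            carry["inputResponses"] = {
                key: answer(req) for key, req in result["inputRequests"].items()
            }
        if "requestState" in result:
            carry["requestState"] = result["requestState"]  # echoed unchanged
    raise RuntimeError(f"{name} did not complete in {max_rounds} rounds")
```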

> [!NOTE]
>
> The legacy pattern of a server calling `server.elicitInput` (the test servers'
> `collect_elicitation` preset) **errors** on a 2026-07-28 connection, because
> server-to-client requests aren't allowed there. MRTR is its modern
> replacement.

![](https://mintcdn.com/mcp/gk28X8wi_tbRYzej/images/inspector/mrtr-pending-request.png?fit=max\&auto=format\&n=gk28X8wi_tbRYzej\&q=85\&s=99f8acb7f845a12aed42bcea4d310fee)

An MRTR round paused at the pending-request modal, tagged input_required. Answering it retries the original request.

![](https://mintcdn.com/mcp/pUebPdrb6PY5_mfH/images/inspector/mrtr-protocol-conversation.png?fit=max\&auto=format\&n=pUebPdrb6PY5_mfH\&q=85\&s=b083d8127a7a67028fcd9702b25aeac1)

The monitoring sidebar's Protocol tab after mrtr_confirm completes. Both tools/call rounds sit inside one MRTR conversation, Round 1 tagged input_required and Round 2 complete, while unrelated traffic stays outside it.

***

## Tools: mirrored headers and excluded tools

[SEP-2243](/seps/2243-http-standardization) lets a tool annotate an argument with `x-mcp-header`, asking a Streamable HTTP client to mirror that argument's value into an `Mcp-Param-*` request header.

The Inspector surfaces both halves of that contract in the **Tools** tab:

* A tool with a **valid** annotation shows a **"Mirrored request headers (SEP-2243)"** section in its detail panel, for example `city -> Mcp-Param-City`.
* A tool with an **invalid** annotation (say, a header name of `"Bad Header"`, where the space makes it an invalid RFC 9110 token) appears struck through in the sidebar under an **"Excluded (SEP-2243)"** divider, with the reason on hover. A conforming client MUST drop such a tool from its `tools/list` results; the Inspector shows you *why* it was dropped instead of silently hiding it.

Reproduce with `test-servers/configs/xmcpheader-modern-http.json`.
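
Both halves can be sketched as a single pass over the tool list. The helpers `mirrored_headers` and `partition_tools` and the sample schemas are hypothetical, and the sketch assumes `x-mcp-header` sits on a property of the tool's `inputSchema`. It checks only the RFC 9110 token rule; SEP-2243 may define further validity and value-encoding rules that are left out here.

```python
import re

# RFC 9110 token: one or more tchar characters.
TOKEN = re.compile(r"[!#$%&'*+\-.^_`|~0-9A-Za-z]+")


def mirrored_headers(tool: dict) -> dict:
    """Map argument name to header name; raise on an invalid annotation."""
    headers = {}
    # Assumption: the annotation lives on an inputSchema property.
    for arg, schema in tool.get("inputSchema", {}).get("properties", {}).items():
        if "x-mcp-header" not in schema:
            continue
        name = schema["x-mcp-header"]
        if not isinstance(name, str) or not TOKEN.fullmatch(name):
            raise ValueError(f"{name!r} is not a valid RFC 9110 token")
        headers[arg] = f"Mcp-Param-{name}"
    return headers


def partition_tools(tools: list) -> tuple:
    """Return usable tools with their headers, and excluded ones with a reason."""
    usable, excluded = {}, {}
    for tool in tools:
        try:
            usable[tool["name"]] = mirrored_headers(tool)
        except ValueError as reason:
            excluded[tool["name"]] = str(reason)
    return usable, excluded


# Hypothetical schemas; the second tool's argument name is made up.
tools = [
    {"name": "get_weather", "inputSchema": {"properties": {
        "city": {"type": "string", "x-mcp-header": "City"}}}},
    {"name": "invalid_header_tool", "inputSchema": {"properties": {
        "value": {"type": "string", "x-mcp-header": "Bad Header"}}}},
]
usable, excluded = partition_tools(tools)
print(usable)  # {'get_weather': {'city': 'Mcp-Param-City'}}
```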

> [!NOTE]
>
> On a modern connection the Inspector mirrors `x-mcp-header` arguments into
> `Mcp-Param-*` headers itself, in all three clients. In the **web** client the
> headers are added by the Inspector's Node backend, which issues the upstream
> request, so they reach the server even though the browser never sends them.

![](https://mintcdn.com/mcp/pUebPdrb6PY5_mfH/images/inspector/tools-sep2243.png?fit=max\&auto=format\&n=pUebPdrb6PY5_mfH\&q=85\&s=0e011c3012332c0a74d0f57fc84a5cf2)

get_weather shows its mirrored city -> Mcp-Param-City header, and the Network sidebar confirms the call carried mcp-param-city: Boston. invalid_header_tool is struck through under the Excluded (SEP-2243) divider.

### `-32602` error panels

In either era, a `tools/call` that fails with `-32602` renders as one of two distinct **error panels**:

* **Unknown Tool**: when the message names a tool the server does not list. Reproduce by calling any name absent from the server's `tools/list`.
* **Invalid Parameters**: any other `-32602`. Reproduce with the `trigger_invalid_params` tool in the config above.

The two share one error code, so the Inspector reads the message to tell them apart. Any other error code renders as a generic failure.
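
One plausible version of that check is sketched below. The helper `error_panel` and its substring test are assumptions for illustration; the Inspector's actual message matching may differ.

```python
INVALID_PARAMS = -32602


def error_panel(error: dict, requested: str, listed_tools: set) -> str:
    """Pick the panel for a failed tools/call from its JSON-RPC error."""
    if error.get("code") != INVALID_PARAMS:
        return "generic failure"
    # Assumed heuristic: the message names the requested tool,
    # and the server's tools/list does not include it.
    if requested not in listed_tools and requested in error.get("message", ""):
        return "Unknown Tool"
    return "Invalid Parameters"
```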

***

## Network and Protocol: headers and the error taxonomy

The modern era standardizes a set of `Mcp-*` HTTP headers and introduces a richer JSON-RPC error taxonomy ([SEP-2243](/seps/2243-http-standardization) / [SEP-2575](/seps/2575-stateless-mcp)). The two monitoring tabs divide the work:

* The **Network** tab is the HTTP view: mirrored `Mcp-*` headers are highlighted and sentinel values are decoded.
* The **Protocol** tab is the JSON-RPC view: each spec error renders distinctly rather than as a generic failure.

`test-servers/configs/modern-network-http.json` serves four tools that produce a real HTTP status plus a JSON-RPC error body, one per class:

| Tool | HTTP | JSON-RPC code | Meaning |
| - | - | - | - |
| `trigger_header_mismatch` | `400` | `-32020` | A required mirrored header was missing or wrong. |
| `trigger_missing_capability` | `400` | `-32021` | The request omitted a client capability the server requires. |
| `trigger_unsupported_version` | `400` | `-32022` | Unsupported version; supported versions in `data.supported`. |
| `trigger_method_not_found` | `404` | `-32601` | Method not found. |
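
Three of the four classes share HTTP `400`, so the status alone cannot identify the failure; the JSON-RPC code in the body does. The sketch below illustrates that lookup. The helper `describe_failure`, its output wording, and the sample body are hypothetical.

```python
import json

# JSON-RPC code -> short label, paraphrased from the table.
SPEC_ERRORS = {
    -32020: "header mismatch",
    -32021: "missing client capability",
    -32022: "unsupported version",
    -32601: "method not found",
}


def describe_failure(status: int, body: str) -> str:
    """Combine the HTTP view and the JSON-RPC view into one line."""
    error = json.loads(body)["error"]
    label = SPEC_ERRORS.get(error["code"], "generic failure")
    line = f"HTTP {status}, {error['code']}: {label}"
    if error["code"] == -32022:
        # The server lists what it does support in data.supported.
        supported = error.get("data", {}).get("supported", [])
        line += f" (supported: {', '.join(supported)})"
    return line


# Hypothetical response body, for illustration only.
body = json.dumps({"jsonrpc": "2.0", "id": 1, "error": {
    "code": -32022, "message": "unsupported",
    "data": {"supported": ["2026-07-28"]}}})
print(describe_failure(400, body))
# HTTP 400, -32022: unsupported version (supported: 2026-07-28)
```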

![](https://mintcdn.com/mcp/gk28X8wi_tbRYzej/images/inspector/network-modern-headers.png?fit=max\&auto=format\&n=gk28X8wi_tbRYzej\&q=85\&s=7df4c01f5ab68aa7632ac3b5a5866b42)

The Network tab shows the HTTP layer; here, the 400 Bad Request the strict server answered with.

![](https://mintcdn.com/mcp/gk28X8wi_tbRYzej/images/inspector/protocol-modern-error.png?fit=max\&auto=format\&n=gk28X8wi_tbRYzej\&q=85\&s=d578ea8262ff327e4d61d3697937900b)

The Protocol tab renders the same failure as a typed spec error: -32022 UnsupportedProtocolVersion, with the versions the server does support.

***

## Cancellation

On a legacy connection, cancelling an in-flight tool call sends `notifications/cancelled`. On a modern Streamable HTTP connection the Inspector instead closes that request's own SSE response stream, which is the 2026-07-28 cancellation signal. Over stdio, cancellation is still `notifications/cancelled`.

Reproduce with `test-servers/configs/cancellation-modern-http.json`: run `slow_task`, click **Cancel** after a few seconds, and the server's terminal prints how far the task got before it stopped.
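
The choice depends on both the era and the transport, as this minimal sketch shows. The function `cancel`, its `notify` and `close_stream` callables, and the transport labels are hypothetical.

```python
from typing import Callable


def cancel(
    era: str,
    transport: str,  # hypothetical labels: "streamable-http" or "stdio"
    request_id: int,
    notify: Callable[[dict], None],       # hypothetical: send a notification
    close_stream: Callable[[int], None],  # hypothetical: close one SSE response
) -> None:
    """Signal cancellation of one in-flight request."""
    if era == "modern" and transport == "streamable-http":
        close_stream(request_id)  # closing the stream is the signal
        return
    # Legacy connections, and stdio in either era.
    notify({
        "jsonrpc": "2.0",
        "method": "notifications/cancelled",
        "params": {"requestId": request_id},
    })
```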

***

## Sessions

A legacy Streamable HTTP connection may carry a server-assigned session id (`Mcp-Session-Id`), which the client tears down with an HTTP `DELETE`. A modern connection is **sessionless and per-request**: with no session id the client SDK sends no `DELETE` to the server, so disconnect is purely local.
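
The teardown rule hinges on whether a session id exists, as in this sketch. The helper `teardown_request` and the sample URL and id are hypothetical; the code builds the request without sending it.

```python
from typing import Optional
from urllib.request import Request


def teardown_request(url: str, session_id: Optional[str]) -> Optional[Request]:
    """Build the DELETE that ends a session, or None when there is no session."""
    if session_id is None:
        return None  # nothing to tear down; disconnect is purely local
    return Request(url, method="DELETE", headers={"Mcp-Session-Id": session_id})


# Hypothetical URL and session id.
legacy = teardown_request("http://localhost:3000/mcp", "abc123")
modern = teardown_request("http://localhost:3000/mcp", None)
print(legacy.get_method())  # DELETE
print(modern)               # None
```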

A legacy connection also opens a standalone `GET` notification stream after `initialize`, to carry notifications that do not belong to any request. The legacy-only **Suppress Notification Stream** option in **Server Settings** skips that stream, so you can inspect a server that cannot serve a second concurrent request. Modern connections never open the stream, so the option does not apply to them.

Sessionless operation has a practical consequence for your own test servers. A stateless modern handler constructed per request cannot hold state between calls, which is why `test-servers/configs/subscriptions-modern-http.json`, unlike its legacy counterpart, omits an `update_resource` tool: the mutation would run against a throwaway server instance and be invisible to the next read.
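
A toy model makes the lost write concrete. `ToyServer`, `update_then_read`, and the resource URI are hypothetical stand-ins, not the test servers' code.

```python
from typing import Callable

URI = "demo://note"  # hypothetical resource URI


class ToyServer:
    """Hypothetical server that keeps its resources in instance memory."""

    def __init__(self) -> None:
        self.resources = {URI: "original"}

    def update_resource(self, uri: str, text: str) -> None:
        self.resources[uri] = text

    def read_resource(self, uri: str) -> str:
        return self.resources[uri]


def update_then_read(get_server: Callable[[], ToyServer]) -> str:
    """Two separate requests, each asking for a server to handle it."""
    get_server().update_resource(URI, "changed")
    return get_server().read_resource(URI)


session_server = ToyServer()
print(update_then_read(lambda: session_server))  # changed (one shared instance)
print(update_then_read(ToyServer))               # original (new instance each time)
```

To make a mutation visible under per-request construction, keep the state outside the handler, for example in a module-level store or a database.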