# Recipes
Source: https://modelcontextprotocol.io/docs/2026-07-28/tools/inspector/recipes

Practical guides for transports, importing configs, reviewing MCP Apps, Docker, network hosting, and persistent connections with mcpdo

## Connecting stdio vs. HTTP servers

### stdio

A stdio server is a process the Inspector spawns. The positional arguments form its command line:

```bash theme={null}
mcp-inspector node build/index.js -- --verbose --config /etc/myserver.conf
```

Put `--` before any arguments meant for your server. Without the separator, the Inspector would
parse `--verbose` and `--config` itself, and they would never reach the server.

Give the process environment variables with `-e` and a working directory with `--cwd`:

```bash theme={null}
mcp-inspector -e API_KEY=abc123 -e REGION=us-east-1 --cwd ~/projects/my-server \
  node build/index.js
```

The server's `stderr` lands in the **Console** tab (press `o` in the TUI). Most stdio servers write their diagnostics to `stderr`, so check that tab first when a connection fails for no visible reason.
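To see what the spawned process actually received, one option is a small wrapper that reports its working directory, an environment variable, and its arguments before handing over to the server. This is a minimal sketch: the `show-launch.sh` name is hypothetical, and `REGION` is just the variable from the example above.

```bash
# show-launch.sh is a hypothetical helper, not part of the Inspector.
cat > show-launch.sh <<'EOF'
#!/usr/bin/env bash
# stdout carries the MCP messages, so all diagnostics go to stderr.
{
  printf 'cwd: %s\n' "$PWD"
  printf 'REGION: %s\n' "${REGION:-<unset>}"
  printf 'arg: %s\n' "$@"
} >&2
# Replace the wrapper with the real server, keeping stdin and stdout intact.
exec "$@"
EOF
chmod +x show-launch.sh
```

Launching `mcp-inspector -e REGION=us-east-1 "$PWD/show-launch.sh" node build/index.js -- --verbose` should then show one `arg:` line per argument in the Console tab. Avoid printing secrets such as `API_KEY` this way.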

### HTTP and SSE

```bash theme={null}
mcp-inspector --server-url https://api.example.com/mcp --transport http \
  --header "X-Tenant: acme"
```

`--transport` accepts `http` (Streamable HTTP) and `sse`. If the server is protected, see [Authorization](/docs/2026-07-28/tools/inspector/authorization): no setup is needed in advance, because when the server answers `401` the Inspector runs the OAuth flow described there and retries the connection.

For an HTTP server, also decide its [protocol era](/docs/2026-07-28/tools/inspector/protocol-eras). The default is `legacy`; set `modern` or `auto` in Server Settings (or `protocolEra` in the catalog file) to exercise the 2026-07-28 behavior. For an ad-hoc target, pass it at launch with `--protocol-era legacy|auto|modern`.
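A quick way to compare eras is to run the same request once per era. The sketch below assumes `--protocol-era` is accepted alongside `--cli` and that a failed request exits non-zero; `check_eras` is a hypothetical helper name.

```bash
# check_eras is a hypothetical helper. It lists tools once per protocol era.
check_eras() {
  local url="$1" era failed=0
  for era in legacy modern; do
    # Assumption: the CLI exits non-zero when the request fails.
    if mcp-inspector --cli --transport http --server-url "$url" \
        --protocol-era "$era" --method tools/list > /dev/null; then
      echo "$era: ok"
    else
      echo "$era: failed"
      failed=1
    fi
  done
  return "$failed"
}

# Usage: check_eras https://api.example.com/mcp
```

The loop names each era explicitly instead of using `auto`, so a failure points at one specific era.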

## Importing an existing client config

On the Servers screen, **Add Servers** can import MCP servers you have already configured
elsewhere instead of retyping them. It parses Claude Desktop, Cursor, Cline, and VS Code client
configs directly, and it also reads a server's own [MCP Registry](/registry/about) `server.json`.

A `server.json` import shows a launch preview before anything is saved: the exact command the Inspector will run and the value of every environment variable it sets. Variables that change what the command runs, such as `NODE_OPTIONS` or `npm_config_registry`, are flagged as runtime control, and you must confirm them before the server can be added.

Import merges into the active [catalog](/docs/2026-07-28/tools/inspector/configuration#choosing-servers)
(the Inspector's writable server list). When an imported server's id is already taken, you
choose whether to overwrite, skip or rename it. If you'd rather not touch your catalog at all,
launch read-only against the other client's file instead:

```bash theme={null}
mcp-inspector --config ~/Library/Application\ Support/Claude/claude_desktop_config.json
```

`--config` guarantees the file is served as-is and never written, seeded, or migrated.

![](https://mintcdn.com/mcp/gk28X8wi_tbRYzej/images/inspector/import-config.png?fit=max&auto=format&n=gk28X8wi_tbRYzej&q=85&s=c9f5229c2d827f4bcab37938879f21f2)

Add Servers offers import from an existing client config or from a registry server.json.

## Reviewing an MCP App

[MCP Apps](/extensions/apps/overview) are tools that carry a UI widget. For an automated reviewer (CI or an agent), use the CLI for every check that returns JSON, and open a browser only to inspect the rendered widget.

**1. Probe the security posture without calling the tool**

```bash theme={null}
mcp-inspector --cli --transport http --server-url https://example.com/mcp \
  --method tools/call --tool-name <tool> --app-info --advertise-apps
```

`--advertise-apps` makes the CLI claim MCP Apps support at `initialize`. It is off by default because the CLI cannot render an app, but a server that shows its app tools only to app-capable clients would otherwise report no app.

The command prints one JSON line on stdout (pretty-printed here for readability). It exits `0` if the tool has an app and `2` if not, so an `&&` chain short-circuits:

```json theme={null}
{
  "hasApp": true,
  "toolName": "get_pros",
  "resourceUri": "ui://pros/view.html",
  "csp": { "connectDomains": ["https://api.example.com"] },
  "permissions": { "clipboardWrite": {} },
  "prefersBorder": true,
  "resourceMimeType": "text/html;profile=mcp-app"
}
```

`csp` and `permissions` (and `domain`, when the resource declares one) live on the UI **resource** rather than the tool, so `--app-info` reads that resource. The tool is never called.

**2. Get the full result payload, still with no browser**

```bash theme={null}
mcp-inspector --cli --transport http --server-url https://example.com/mcp \
  --method tools/call --tool-name <tool> --tool-args-json '{"zip":"10001"}' --format json
```
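Steps 1 and 2 can be chained on the probe's exit code, so the tool is only called when it has an app. A minimal sketch: `review_app` is a hypothetical helper, and the probe exits `0` for a tool with an app, `2` for one with no app, and `5` for a missing tool.

```bash
# review_app is a hypothetical helper: review_app <server-url> <tool> <args-json>
review_app() {
  local url="$1" tool="$2" args="$3" rc=0
  local base=(--cli --transport http --server-url "$url"
              --method tools/call --tool-name "$tool")

  # Step 1: probe the UI resource without calling the tool.
  mcp-inspector "${base[@]}" --app-info --advertise-apps || rc=$?

  case "$rc" in
    0) # Step 2: the tool has an app, so fetch the full result payload.
       mcp-inspector "${base[@]}" --tool-args-json "$args" --format json ;;
    2) echo "$tool has no app, skipping the call" >&2
       return 2 ;;
    5) echo "$tool not found on the server" >&2
       return 5 ;;
    *) # Pass any other exit code on to the caller.
       echo "mcp-inspector exited with code $rc" >&2
       return "$rc" ;;
  esac
}

# Usage: review_app https://example.com/mcp get_pros '{"zip":"10001"}'
```

Unlike a plain `&&` chain, the `case` lets a CI job tell "no app" apart from a missing tool.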

**3. Launch the web Inspector once, loopback-only**

```bash theme={null}
TOKEN="$(openssl rand -hex 24)"
HOST=127.0.0.1 CLIENT_PORT=6274 MCP_SANDBOX_PORT=6275 \
MCP_AUTO_OPEN_ENABLED=false MCP_INSPECTOR_API_TOKEN="$TOKEN" \
mcp-inspector --web &
```

Pinning `MCP_SANDBOX_PORT` keeps the address explicit: the app's UI is served from a separate sandbox port, and your automation needs to know where it is.

**4. Navigate one deep link to a rendered widget**

```
http://127.0.0.1:6274/?serverUrl=<encoded url>&transport=http&autoConnect=<TOKEN>&openApp=<tool>&appArgs=<base64url(JSON)>&autoOpen=<TOKEN>
```

`appArgs` is the tool's arguments as base64url-encoded JSON, and every deep-link parameter is described under [Deep links](/docs/2026-07-28/tools/inspector/web#deep-links). `autoConnect` and `autoOpen` must both equal the session token, since `autoOpen` fires a tool call straight from the URL and needs the same gate as `autoConnect`.
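The two encodings are easy to get wrong by hand, so here is one way to assemble the link. The helper names are hypothetical and the input URL is assumed to be ASCII.

```bash
# Hypothetical helper: percent-encode everything outside the unreserved set (ASCII input).
urlencode() {
  local LC_ALL=C s="$1" i c
  for ((i = 0; i < ${#s}; i++)); do
    c="${s:i:1}"
    case "$c" in
      [A-Za-z0-9._~-]) printf '%s' "$c" ;;
      *) printf '%%%02X' "'$c" ;;
    esac
  done
}

# Hypothetical helper: base64 with the URL-safe alphabet.
b64url() { printf '%s' "$1" | base64 | tr -d '\n' | tr '+/' '-_'; }

# Hypothetical helper: deep_link <server-url> <tool> <args-json> <token>
deep_link() {
  # The same token gates both autoConnect and autoOpen.
  printf 'http://127.0.0.1:6274/?serverUrl=%s&transport=http&autoConnect=%s&openApp=%s&appArgs=%s&autoOpen=%s\n' \
    "$(urlencode "$1")" "$4" "$(urlencode "$2")" "$(b64url "$3")" "$4"
}

# Usage: deep_link https://example.com/mcp get_pros '{"zip":"10001"}' "$TOKEN"
```

The token from step 3 is hexadecimal, so it needs no encoding. The link embeds that token, so keep it out of shared logs.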

**5. Wait on a deterministic signal instead of sleeping**

The Apps screen exposes a stable automation contract. Poll these attributes until they reach a final value:

| Selector | Attribute | Values |
| - | - | - |
| `[data-testid="apps-form"]` | `data-app-status` | `idle`, then `loading`, then `ready` or `error` (on `error`, `data-app-error` carries the reason) |
| `[data-testid="connection-status"]` | `data-status` | `disconnected`, `connecting`, then `connected` or `error` (`data-error-message` has the detail) |
| `[data-testid="connection-status"]` | `data-deeplink` | `parsed`, `rejected`, or `none` (`none` means no deep link was given, `rejected` means one was refused) |
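The polling logic might look like the sketch below. It assumes you supply a reader command from your own browser-automation tooling that takes a selector and an attribute name and prints the attribute's current value; that reader, `wait_for_app`, and the timeout and interval values are all hypothetical.

```bash
# Hypothetical helper: wait_for_app <reader-command> [timeout-seconds]
# Assumption: "<reader> <selector> <attribute>" prints the attribute value.
wait_for_app() {
  local reader="$1" deadline=$((SECONDS + ${2:-30}))
  local conn='[data-testid="connection-status"]' form='[data-testid="apps-form"]'

  while ((SECONDS < deadline)); do
    # Fail early if the deep link was refused or the connection broke.
    if [ "$("$reader" "$conn" data-deeplink)" = rejected ]; then
      echo "deep link rejected" >&2
      return 1
    fi
    if [ "$("$reader" "$conn" data-status)" = error ]; then
      "$reader" "$conn" data-error-message >&2
      return 1
    fi
    case "$("$reader" "$form" data-app-status)" in
      ready) return 0 ;;
      error) "$reader" "$form" data-app-error >&2
             return 1 ;;
    esac
    sleep 0.25 # still idle or loading, poll again
  done
  echo "timed out waiting for the app" >&2
  return 124
}
```

Checking the connection attributes on every pass means a rejected link or a failed connection reports its own reason instead of surfacing as a timeout.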

## Docker

A container image is published to GitHub Container Registry for `linux/amd64` and `linux/arm64`:

```bash theme={null}
docker run --rm -p 127.0.0.1:6274:6274 ghcr.io/modelcontextprotocol/inspector
```

Read the [session token](/docs/2026-07-28/tools/inspector/web#the-session-token) from the container logs, or pin it with `-e MCP_INSPECTOR_API_TOKEN=<value>`.

The image defaults to `--web`, bound to `0.0.0.0:6274` with browser auto-open off, and runs as the non-root `node` user (uid `1000`), which cannot modify the installed package. It sets `DANGEROUSLY_BIND_ALL_INTERFACES=true` because a container must bind the wildcard address to be reachable through `-p`. Its entrypoint is [`tini`](https://github.com/krallin/tini), which forwards signals and reaps the processes that `npx`-launched stdio servers leave behind, so `docker run --init` is unnecessary (add `--init` only if you override the entrypoint).

> [!WARNING]
>
> **Keep the `127.0.0.1:` prefix on every published port.** A bare
> `-p 6274:6274` publishes on every host interface, putting a backend that spawns
> processes, and the page that discloses its token, on your local network. The
> image's `DANGEROUSLY_BIND_ALL_INTERFACES` covers the container's interfaces,
> not the host's. See
> [Publish the port on loopback only](/docs/2026-07-28/tools/inspector/security#publish-the-port-on-loopback-only).

To use the **Apps** tab, also publish the MCP Apps sandbox port, `6275`. An app that declares `_meta.ui.domain` needs `6278` as well. Publish each on the same port number inside and out, since the browser is handed the in-container port:

```bash theme={null}
docker run --rm -p 127.0.0.1:6274:6274 -p 127.0.0.1:6275:6275 \
  ghcr.io/modelcontextprotocol/inspector
```
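Both rules (loopback prefix, same number inside and out) can be enforced by generating the `-p` flags instead of typing them. A minimal sketch, where `run_inspector` is a hypothetical wrapper:

```bash
# Hypothetical wrapper: run_inspector <port>...
run_inspector() {
  local publish=() port
  for port in "$@"; do
    # Loopback only, with the same port number on the host and in the container.
    publish+=(-p "127.0.0.1:${port}:${port}")
  done
  docker run --rm "${publish[@]}" ghcr.io/modelcontextprotocol/inspector
}

# Usage (web UI, sandbox, and the port for apps that declare _meta.ui.domain):
#   run_inspector 6274 6275 6278
```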

### Keeping your servers and secrets

The server list, OAuth state and secrets live under `/home/node/.mcp-inspector`, in the container's writable layer, so `--rm` discards them and every run starts empty. Mount a volume there to keep them:

```bash theme={null}
docker run --rm -p 127.0.0.1:6274:6274 \
  -v mcp-inspector-data:/home/node/.mcp-inspector \
  ghcr.io/modelcontextprotocol/inspector
```

A container has no OS keychain, so where secrets go depends on that volume:

| Situation | Secret store | Survives a restart? |
| - | - | - |
| **No volume** on `/home/node/.mcp-inspector` | Memory | No, session only |
| **With** that volume | `secrets.json` on the volume, mode `0600` | Yes |

If you bind-mount a host directory instead of a named volume, it keeps its host ownership. On Linux, either add `--user "$(id -u):$(id -g)"` or `chown` the directory to uid `1000`; otherwise saves fail with `EACCES`. Don't bind-mount the secrets file on its own: it isn't recognized as durable, and it can't be replaced atomically.
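The `--user` variant could be wrapped as below. This is a sketch for a Linux host; `run_with_bind_mount` and the example directory are hypothetical, and the path must be absolute.

```bash
# Hypothetical wrapper: run_with_bind_mount <absolute-host-dir>
run_with_bind_mount() {
  local dir="$1"
  # Create the directory first: with -v, Docker creates a missing one as root.
  mkdir -p "$dir" || return 1
  # Run as the host user so files in the mounted directory stay writable.
  docker run --rm -p 127.0.0.1:6274:6274 \
    --user "$(id -u):$(id -g)" \
    -v "$dir:/home/node/.mcp-inspector" \
    ghcr.io/modelcontextprotocol/inspector
}

# Usage: run_with_bind_mount "$HOME/mcp-inspector-data"
```

It mounts the whole directory rather than the secrets file alone, for the reason given above.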

> [!WARNING]
>
> **Mounting that volume turns on file storage of secrets, and without a key the file is plaintext.** Every OAuth token acquired, and every client secret and stdio `env:` value you save, is then written to `secrets.json` on the volume. It is readable by root and every member of the host's `docker` group, and by anyone who gets a backup, snapshot or copy of the volume.
>
> Give it a key, generated into a file that only you can read and that sits outside the volume, its backups and any repository:
>
> ```bash theme={null}
> mkdir -p ~/.config/mcp-inspector
> (umask 077 && openssl rand -base64 32 > ~/.config/mcp-inspector/secret-key)
> ```
>
> Even encrypted, secrets on disk carry moderate risk. See [what the file store protects against](/docs/2026-07-28/tools/inspector/security#what-the-file-store-protects-against).

Hand the key to the container **as a file** with `MCP_INSPECTOR_SECRET_KEY_FILE`, not as an environment variable. A key passed with `-e MCP_INSPECTOR_SECRET_KEY=…` is readable by anyone who can run `docker inspect` or `docker exec`.

> [tab] docker run
>
> ```bash theme={null}
> docker run --rm -p 127.0.0.1:6274:6274 \
>   -v mcp-inspector-data:/home/node/.mcp-inspector \
>   -v "$HOME/.config/mcp-inspector/secret-key:/run/secrets/mcp_inspector_secret_key:ro" \
>   -e MCP_INSPECTOR_SECRET_KEY_FILE=/run/secrets/mcp_inspector_secret_key \
>   ghcr.io/modelcontextprotocol/inspector
> ```

> [tab] Compose secrets
>
> ```yaml theme={null}
> services:
>   inspector:
>     image: ghcr.io/modelcontextprotocol/inspector
>     ports: ["127.0.0.1:6274:6274"]
>     volumes: ["mcp-inspector-data:/home/node/.mcp-inspector"]
>     environment:
>       MCP_INSPECTOR_SECRET_KEY_FILE: /run/secrets/mcp_inspector_secret_key
>     secrets: [mcp_inspector_secret_key]
> secrets:
>   mcp_inspector_secret_key:
>     file: ${HOME}/.config/mcp-inspector/secret-key
> volumes:
>   mcp-inspector-data:
> ```

Without Swarm, Compose secrets are bind mounts that keep the host file's owner and mode, so the `0600` key file must be owned by uid `1000`. On a Linux host where your uid is different, run `sudo chown 1000 ~/.config/mcp-inspector/secret-key` rather than loosening its mode. Supply the **same** key on every run.

If the key file is missing, unreadable or empty, or both key variables are set, the Inspector **refuses to read or write the secrets file** rather than falling back to plaintext, and says why in the log and in the settings dialogs' footer. Everything else about the store (selection order, location, permissions) is under [Where secrets are stored](/docs/2026-07-28/tools/inspector/configuration#where-secrets-are-stored).
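These key-file requirements can be checked on the host before starting the container. The sketch below never overwrites an existing key and then verifies content, mode, and owner. Both helper names are hypothetical, and it assumes a Linux host with GNU `stat`.

```bash
# Hypothetical helper: create the key only if it does not exist yet,
# so every run keeps using the same key.
ensure_key_file() {
  local key="$1"
  [ -e "$key" ] && return 0
  mkdir -p "$(dirname "$key")" || return 1
  (umask 077 && openssl rand -base64 32 > "$key")
}

# Hypothetical helper: check_key_file <path> [expected-uid, default 1000]
check_key_file() {
  local key="$1" want_uid="${2:-1000}"
  if [ ! -s "$key" ]; then
    echo "key file is missing or empty: $key" >&2
    return 1
  fi
  # Assumption: GNU stat (-c %a prints the octal mode, -c %u the owner uid).
  if [ "$(stat -c %a "$key")" != 600 ]; then
    echo "key file mode should be 0600" >&2
    return 1
  fi
  if [ "$(stat -c %u "$key")" != "$want_uid" ]; then
    echo "key file should be owned by uid $want_uid" >&2
    return 1
  fi
}

# Usage:
#   KEY="$HOME/.config/mcp-inspector/secret-key"
#   ensure_key_file "$KEY" && check_key_file "$KEY"
```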

### Health checks and other modes

The image's `HEALTHCHECK` probes the web UI at the address `HOST` binds, over `https` when `INSPECTOR_TLS_KEY_PATH` and `INSPECTOR_TLS_CERT_PATH` are set. `--cli` and `--tui` have no web server, so the probe detects those modes from the container's arguments and reports healthy while they run. An external orchestrator (a Kubernetes probe, a Compose `healthcheck`) can call `GET /healthz` on the web port, which needs no token and returns only `{"status":"ok"}`.
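A script that starts the container can use the same endpoint to wait until the web UI is up. A minimal sketch, assuming `curl` is available on the host; `wait_healthy` and its retry count are hypothetical.

```bash
# Hypothetical helper: wait_healthy [base-url] [attempts]
wait_healthy() {
  local base="${1:-http://127.0.0.1:6274}" tries="${2:-30}" i body
  for ((i = 0; i < tries; i++)); do
    # /healthz needs no token; -f makes curl fail on HTTP error statuses.
    if body="$(curl -fs --max-time 2 "$base/healthz")" &&
        [ "$body" = '{"status":"ok"}' ]; then
      return 0
    fi
    sleep 1
  done
  echo "Inspector did not become healthy at $base" >&2
  return 1
}
```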

`<target>` below is an [ad-hoc target](/docs/2026-07-28/tools/inspector/configuration#ad-hoc-targets): a positional stdio command, or `--server-url <url> --transport http`.

```bash theme={null}
docker run --rm ghcr.io/modelcontextprotocol/inspector --cli <target> --method tools/list
```

> [!WARNING]
>
> **If you remap the published port, set `ALLOWED_ORIGINS`.** With
> `-p 127.0.0.1:8080:6274` the browser's origin becomes `http://localhost:8080`,
> which no longer matches the in-container port, so connection attempts fail with
> `403`. Either run with `-e CLIENT_PORT=8080 -p 127.0.0.1:8080:8080`, or set
> `-e ALLOWED_ORIGINS=http://localhost:8080,http://127.0.0.1:8080`.

## Hosting on a network

The Inspector binds `127.0.0.1` by default and its backend spawns processes, so treat exposing it to a network as a deliberate decision.

The Inspector refuses to bind the **wildcard** all-interfaces addresses (`0.0.0.0`, `::`, and every equivalent spelling) unless you set `DANGEROUSLY_BIND_ALL_INTERFACES=true`. Binding a **specific** address needs no opt-in, because it is one deliberate exposure. A wildcard bind exposes every interface at once, which is the shape DNS-rebinding attacks target.

| Goal | What to do |
| - | - |
| **Reach it from another machine on the LAN** | `HOST=192.168.1.50`. The default origin allow-list follows the bind host, so `http://192.168.1.50:6274` is accepted with no further config. |
| **Behind TLS or a reverse proxy** | The browser's `Origin` becomes the public origin, which won't match the bind host. Set `ALLOWED_ORIGINS=https://inspector.example.com`, and for MCP Apps set `MCP_SANDBOX_FULL_ADDRESS` (see below). If the proxy rewrites `Host` to a name that is not in `ALLOWED_ORIGINS`, also set `MCP_INSPECTOR_ALLOWED_HOSTS=inspector.example.com` (or `.example.com` for a domain and its subdomains), or the backend answers `403`. Without a proxy, `INSPECTOR_TLS_KEY_PATH` and `INSPECTOR_TLS_CERT_PATH` serve the UI itself over `https`. |
| **Wildcard bind (containers)** | Set `DANGEROUSLY_BIND_ALL_INTERFACES=true`. Loopback access still works out of the box; reaching it at a non-loopback address needs `ALLOWED_ORIGINS`. |

> [!WARNING]
>
> `ALLOWED_ORIGINS` **replaces** the default list rather than merging with it. List every origin you'll browse from, including the loopback forms you want to keep:
>
> ```
> ALLOWED_ORIGINS=http://localhost:6274,http://127.0.0.1:6274,http://192.168.1.50:6274
> ```
>
> Each entry must include the scheme; a scheme-less value is dropped with a warning. A blank value does **not** disable the check; it falls back to the default. There is no knob to turn origin validation off.
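Because the list replaces the default, it can help to generate it so the loopback entries and the scheme are never forgotten. A small sketch for plain `http` origins on one port; `allowed_origins` is a hypothetical helper.

```bash
# Hypothetical helper: allowed_origins <port> [extra-host]...
allowed_origins() {
  local port="$1" host
  shift
  # Start with the loopback forms, since the default list is replaced.
  local list="http://localhost:${port},http://127.0.0.1:${port}"
  for host in "$@"; do
    list+=",http://${host}:${port}" # every entry carries its scheme
  done
  printf '%s\n' "$list"
}

# Usage:
#   HOST=192.168.1.50 ALLOWED_ORIGINS="$(allowed_origins 6274 192.168.1.50)" mcp-inspector --web
```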

Three further caveats when going off loopback:

* **MCP Apps need their sandbox port reachable too.** It's a separate listener (`6275` by default, set with `MCP_SANDBOX_PORT`), so expose or forward it alongside the web port.
* **Behind TLS or a reverse proxy, give MCP Apps their public addresses.** By default the sandbox is advertised as `http://<bind host>:6275`, which an `https://` page blocks as mixed content. Set `MCP_SANDBOX_FULL_ADDRESS` (for example `https://inspector-sandbox.example.com/sandbox`) and, for apps that declare `_meta.ui.domain`, `MCP_APP_ORIGIN_FULL_ADDRESS` (for example `https://inspector-apps.example.com`). Each needs its own hostname or port; an address that shares the Inspector's origin is refused.
* **MCP Apps can't render at a bare IPv6 literal.** A bracketed IPv6 literal isn't a valid CSP host-source, so browse at a name or an IPv4 address.
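Put together, a launch behind a TLS-terminating proxy might look like this. It is a sketch that assumes the proxy runs on the same machine and forwards each public hostname to the matching local port; `launch_behind_proxy` is a hypothetical wrapper that reuses the example hostname pattern above.

```bash
# Hypothetical wrapper: launch_behind_proxy <domain>
launch_behind_proxy() {
  local domain="$1"
  # Assumption: the proxy is local, so the Inspector stays bound to loopback.
  # The UI, the sandbox, and the app origin each get their own hostname.
  HOST=127.0.0.1 CLIENT_PORT=6274 MCP_SANDBOX_PORT=6275 \
  MCP_AUTO_OPEN_ENABLED=false \
  ALLOWED_ORIGINS="https://inspector.${domain}" \
  MCP_SANDBOX_FULL_ADDRESS="https://inspector-sandbox.${domain}/sandbox" \
  MCP_APP_ORIGIN_FULL_ADDRESS="https://inspector-apps.${domain}" \
  mcp-inspector --web
}

# Usage: launch_behind_proxy example.com
```

Add `MCP_INSPECTOR_ALLOWED_HOSTS` if your proxy rewrites `Host` to a name outside `ALLOWED_ORIGINS`.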

Whichever setup you choose, keep authentication on. Do not set `DANGEROUSLY_OMIT_AUTH` on anything reachable by anyone but you. The reasoning is under [Security](/docs/2026-07-28/tools/inspector/security#the-web-backend-and-its-api-token).

## Keeping a connection open with mcpdo

When an exploration spans many calls (a multi-step flow over one session, a log you watch, an agent using a server's tools mid-session), reconnecting for every `--cli` invocation gets in the way. [mcpdo](/docs/2026-07-28/tools/inspector/mcpdo) holds the connection for you:

```bash theme={null}
mcpdo connect my-server
mcpdo @my-server tools/call --task start_job size:=large   # task-augmented on a legacy connection, blocks until the task finishes
mcpdo @my-server tools/call get_job_report
mcpdo @my-server logging/tail          # long-lived; Ctrl-C to stop
mcpdo disconnect my-server
```

A connection runs one call at a time, so commands against the same connection from other shells wait their turn.

The daemon that holds the connection starts automatically and exits about a minute after the last connection closes. After you upgrade the Inspector, a daemon still running from the previous release is refused with `daemon_version_mismatch`; run `mcpdo daemon stop` and the next command starts a fresh one. Read [The mcpdo connection daemon](/docs/2026-07-28/tools/inspector/security#the-mcpdo-connection-daemon) before using it on a shared machine.
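In a script, you may want to always disconnect on the way out. The helper name in the sketch below is hypothetical.

```bash
# Hypothetical helper. The subshell body keeps the EXIT trap local to this call.
fetch_report() (
  server="$1"
  mcpdo connect "$server" || exit 1
  trap 'mcpdo disconnect "$server"' EXIT # runs even if the call fails
  mcpdo "@$server" tools/call get_job_report
)

# Usage: fetch_report my-server
```

If a stale daemon is refused with `daemon_version_mismatch`, run `mcpdo daemon stop` and try again. Stopping the daemon closes every connection it holds, so do this only when nothing else depends on them.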

## Development workflow

A loop that works well in practice:

**1. Start with the CLI**

`--method initialize` confirms that the server starts, completes the handshake,
and reports the capabilities you expect, in about a second and with a
machine-readable answer. Most "it doesn't work" problems surface at this step.

**2. Move to the web client for exploration**

Schema-driven forms, rendered results, and the Protocol tab beside them make
it fast to find the case where a tool misbehaves.

**3. Test the edges**

Invalid inputs, missing required prompt arguments, concurrent calls, and,
for HTTP servers, both protocol eras. Verify the *errors* are as intentional
as the successes.

**4. Lock it in with the CLI**

Turn what you found into a CI assertion: run the CLI with `--format json` and
`--stored-auth-only`, and pipe its output to `jq -e`. With `--stored-auth-only`,
a missing token fails fast instead of starting interactive OAuth. See
[Verify a server in CI](/docs/2026-07-28/tools/inspector/cli#verify-a-server-in-ci)
for the full command.
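As a rough illustration, an assertion that a tool is still listed could look like this. `assert_tool` is a hypothetical helper, and the `jq` filter reads the tool names from `.result.tools` in the JSON output.

```bash
# Hypothetical helper: assert_tool <server-url> <tool-name>
# The subshell body keeps pipefail local, so a CLI failure also fails the check.
assert_tool() (
  set -o pipefail
  # jq -e exits non-zero when the result is false or there is no output.
  mcp-inspector --cli --transport http --server-url "$1" \
    --method tools/list --format json --stored-auth-only |
    jq -e --arg name "$2" \
      '.result.tools | map(.name) | any(. == $name)' > /dev/null
)

# Usage: assert_tool https://example.com/mcp get_pros
```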