# Security
Source: https://modelcontextprotocol.io/docs/2026-07-28/tools/inspector/security

The Inspector's threat model in one place, covering the web backend, Docker, secret storage, stdio servers, and the mcpdo daemon.

The Inspector is a developer tool that holds real credentials and starts real processes. This page gathers what it protects, what it trusts, and where the boundaries sit, so you can decide which setup fits your machine. The configuration and recipe pages link here rather than repeating the reasoning.

The short version:

* **The web backend can spawn processes.** Its API token is what stands between that capability and anything else that can reach the port.
* **Secrets go to the OS keychain when there is one.** Without one, they go to a file that is **plaintext unless you supply a key**, and that fallback happens automatically.
* **stdio servers run as you.** Anything the Inspector can read, a server it starts can usually read too.
* **The mcpdo daemon is a long-lived process holding live connections**, guarded by a token and same-user file permissions.
* **A server under test is untrusted input.** What it sends is escaped, sandboxed or bounded, and the OAuth requests it can steer are kept away from cloud metadata services.

> [!NOTE]
>
> These notes describe v2. The 1.x line receives security fixes only, until it
> reaches end of life on **January 1, 2027**. See the Inspector's [security
> policy](https://github.com/modelcontextprotocol/inspector/blob/main/SECURITY.md).

## The web backend and its API token

The web client is a browser app backed by a Node server that owns the MCP connections. That server can start stdio processes on request, so every `/api/*` route requires a per-launch bearer token (`x-mcp-remote-auth: Bearer <token>`). How the browser obtains it is described under [The session token](/docs/2026-07-28/tools/inspector/web#the-session-token).

What the token does and does not protect:

* **The token is the real guard for non-browser clients.** The origin allow-list (`ALLOWED_ORIGINS`) stops other web pages from driving the backend, but a request that arrives with **no** `Origin` header (curl, a script, any non-browser client) skips that check entirely.
* **A `Host` header allow-list blocks DNS rebinding.** It runs ahead of every route, including `GET /`, and answers `403` to a request whose `Host` is not a loopback name, an IP literal, the bind host, an `ALLOWED_ORIGINS` hostname, or an entry of `MCP_INSPECTOR_ALLOWED_HOSTS`. A DNS-rebinding site therefore cannot load the Inspector's page and read the token (see [Host binding and origins](/docs/2026-07-28/tools/inspector/web#host-binding-and-origins)).
* **`GET /` discloses the token.** The backend injects it into the served HTML so that a reload or a bookmark keeps working. Anyone who can load the page can therefore read the token, which is why the bind address matters more than the token's value. Pinning your own `MCP_INSPECTOR_API_TOKEN` does not change this, since a custom token is disclosed exactly like a generated one.
* **`DANGEROUSLY_OMIT_AUTH=true` removes the guard completely.** Anything that can reach the port can then spawn processes as you and use any OAuth token the Inspector holds. Only `true` or `1` turns auth off; any other value, including `false`, keeps it on.
* **Only `/api/*` is gated.** The page itself, its static assets and `GET /healthz` are served without the token. `/healthz` returns only `{"status":"ok"}`, for container and orchestrator probes.
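The checks above can be modeled as a single function for an `/api/*` request, which makes it easier to see what each one stops. This is a minimal sketch, not the backend's code, and the function names are hypothetical. The bind host and `MCP_INSPECTOR_ALLOWED_HOSTS` entries are folded into `extra_hosts`.

```python
import hmac
import ipaddress
from urllib.parse import urlsplit


def auth_disabled(env):
    # Only "true" or "1" turns auth off; any other value keeps it on.
    return env.get("DANGEROUSLY_OMIT_AUTH") in ("true", "1")


def host_allowed(host_header, allowed_names):
    try:
        # urlsplit drops the port and the brackets around an IPv6 literal.
        name = urlsplit("//" + host_header).hostname or ""
        if name == "localhost" or name.endswith(".localhost") or name in allowed_names:
            return True
        # An entry starting with "." admits that domain and its subdomains.
        if any(n.startswith(".") and (name == n[1:] or name.endswith(n)) for n in allowed_names):
            return True
        ipaddress.ip_address(name)  # raises ValueError unless an IP literal
        return True
    except ValueError:
        return False


def gate(headers, env, token, origins, extra_hosts=()):
    """Hypothetical model: return whether an /api/* request gets through."""
    names = {urlsplit(o).hostname for o in origins} | set(extra_hosts)
    if not host_allowed(headers.get("host", ""), names):
        return False  # answered 403; runs ahead of every route
    origin = headers.get("origin")
    if origin is not None and origin not in origins:
        return False
    if auth_disabled(env):
        return True
    sent = headers.get("x-mcp-remote-auth", "")
    return hmac.compare_digest(sent.encode(), f"Bearer {token}".encode())
```

In this model a request with no `Origin` header passes straight to the token comparison, and with auth disabled nothing is left to stop it.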

### Where the backend listens

The backend binds `127.0.0.1` by default. Binding every interface (`0.0.0.0`, `::` and equivalent spellings) is refused unless you set `DANGEROUSLY_BIND_ALL_INTERFACES=true`. Binding one specific address is allowed without that opt-in, because it is one deliberate exposure rather than all of them at once. See [Hosting on a network](/docs/2026-07-28/tools/inspector/recipes#hosting-on-a-network).
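Catching "equivalent spellings" means comparing parsed addresses rather than strings. A minimal sketch of such a check follows; the function names are hypothetical, and which spellings the Inspector actually recognizes is not specified here.

```python
import ipaddress
import socket


def is_wildcard(host):
    """Hypothetical helper: True if `host` means 'every interface'."""
    host = host.strip("[]")
    try:
        addr = ipaddress.ip_address(host)
    except ValueError:
        try:
            # inet_aton also accepts IPv4 shorthand such as "0".
            addr = ipaddress.ip_address(socket.inet_aton(host))
        except OSError:
            return False  # a hostname, not an address literal
    mapped = getattr(addr, "ipv4_mapped", None)  # e.g. ::ffff:0.0.0.0
    if mapped is not None:
        addr = mapped
    return addr.is_unspecified


def bind_permitted(host, env):
    # A specific address is allowed; a wildcard needs the explicit opt-in.
    opted_in = env.get("DANGEROUSLY_BIND_ALL_INTERFACES") == "true"
    return opted_in or not is_wildcard(host)
```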

> [!WARNING]
>
> Never combine `DANGEROUSLY_OMIT_AUTH` with a non-loopback bind. If you need
> the Inspector reachable by others, put a real access-control boundary in front
> of it: an authenticating reverse proxy, an SSH tunnel, or a private network.

## Docker

The [Docker image](/docs/2026-07-28/tools/inspector/recipes#docker) is built to be small and predictable:

* its `node:22-slim` base is pinned by digest;
* dependency install scripts never run;
* [`tini`](https://github.com/krallin/tini) runs as PID 1 to reap the processes stdio servers leave behind;
* the Inspector runs as the non-root `node` user, which can write only its home directory, while the installed package stays owned by `root`.

Running in the container changes two things about the picture above.

### Publish the port on loopback only

Inside the container the Inspector must bind `0.0.0.0` to be reachable through `-p`, so the image sets `DANGEROUSLY_BIND_ALL_INTERFACES=true`. That opt-in governs the **container's** interfaces, not the host's. Which host interfaces see the Inspector is decided by how you publish the port:

| Publish flag | Reachable from |
| - | - |
| `-p 127.0.0.1:6274:6274` | This machine only. |
| `-p 6274:6274` (bare) | **Every host interface**, so your whole network. |

A bare `-p` puts a process-spawning backend, and the page that discloses its token, on your local network. Keep the `127.0.0.1:` prefix on every published port (`6274`, and `6275` / `6278` if you publish the MCP Apps listeners).
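If you keep the `docker run` line in a script, a small lint can catch a dropped prefix. This is a sketch with a hypothetical function name; it looks only at `-p VALUE`, `--publish VALUE` and `--publish=VALUE`, so other routes to exposure (such as `--network host`) are out of its scope.

```python
import shlex


def exposed_publish_specs(command):
    """Hypothetical lint: return publish specs not pinned to loopback."""
    argv = shlex.split(command)
    # Values that follow a separate -p / --publish flag.
    specs = [v for f, v in zip(argv, argv[1:]) if f in ("-p", "--publish")]
    # Values written in the --publish=VALUE form.
    specs += [a.split("=", 1)[1] for a in argv if a.startswith("--publish=")]
    return [s for s in specs if not s.startswith("127.0.0.1:")]


print(exposed_publish_specs("docker run -p 127.0.0.1:6274:6274 -p 6275:6275 <image>"))
# ['6275:6275']
```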

### The data volume puts secrets on disk

A container has no OS keychain. Without a volume on `/home/node/.mcp-inspector`, secrets stay **in memory** for the session and are lost when the container exits. Mounting that volume to keep your server list also switches secrets to a `secrets.json` file on the volume, and that file is **plaintext unless you supply a key**. It is then readable by root and every member of the host's `docker` group (which is equivalent to root), and by anyone who obtains a backup, snapshot or copy of the volume.

Supply the key as a file with `MCP_INSPECTOR_SECRET_KEY_FILE` (a Docker or Compose secret) rather than as an environment variable: a key passed with `-e MCP_INSPECTOR_SECRET_KEY=…` is visible to anyone who can run `docker inspect` or `docker exec`. The recipe shows both forms.
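As an illustration, the sketch below assembles a `docker run` command in which only the key's path appears in the container's environment. It uses a read-only bind mount as a stand-in for a Docker or Compose secret. The function name is hypothetical, the volume name and the in-container key path match the recipe, and `<image>` is left as a placeholder.

```python
import shlex


def docker_run_argv(image, host_key_path, volume="mcp-inspector-data"):
    # Volume name (above) and in-container key path (below) as in the recipe.
    key_in_container = "/run/secrets/mcp_inspector_secret_key"
    return [
        "docker", "run", "--rm",
        "-p", "127.0.0.1:6274:6274",  # loopback only
        "-v", f"{volume}:/home/node/.mcp-inspector",  # persists secrets.json
        "-v", f"{host_key_path}:{key_in_container}:ro",  # key kept off the volume
        "-e", f"MCP_INSPECTOR_SECRET_KEY_FILE={key_in_container}",  # path only
        image,
    ]


print(shlex.join(docker_run_argv("<image>", "/absolute/path/to/key")))
```

The key file has to be readable by the container's `node` user. This form keeps the key out of `docker inspect` output and out of copies of the volume, but someone who can run `docker exec` can still read the mounted file.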

## Secret storage

The Inspector keeps credentials out of `mcp.json`, `client.json` and `oauth.json` so that sharing, committing or syncing those files does not leak them. These are stored as secrets:

* acquired OAuth tokens (access, refresh and ID tokens), subject to [`MCP_INSPECTOR_PERSIST_TOKENS`](/docs/2026-07-28/tools/inspector/configuration#secret-store-variables), and IdP session tokens from enterprise-managed authorization;
* each server's OAuth client secret, and the enterprise IdP client secret;
* dynamically registered client secrets and their registration access tokens;
* each stdio server's `env:` values.

**`headers` are not secrets.** They are saved in `mcp.json` exactly as written, so a header that carries a credential (an API key, a static `Authorization` value) stays in the file.
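Before sharing or committing `mcp.json`, it may be worth scanning it for such headers. A minimal sketch, assuming servers sit under a top-level `mcpServers` object with a `headers` map each (check your own file's layout); the function name and the name pattern are hypothetical and will miss unusually named headers.

```python
import json
import re

# Hypothetical heuristic: header names that often carry credentials.
SUSPECT = re.compile(r"authorization|api[-_]?key|token|secret|cookie", re.IGNORECASE)


def credential_headers(mcp_json):
    """Return (server, header) pairs that look like credentials."""
    # Assumption: {"mcpServers": {name: {"headers": {...}}}} layout.
    servers = json.loads(mcp_json).get("mcpServers", {})
    return [
        (name, header)
        for name, config in servers.items()
        for header in config.get("headers", {})
        if SUSPECT.search(header)
    ]


sample = '{"mcpServers": {"demo": {"headers": {"X-Api-Key": "k", "Accept": "*/*"}}}}'
print(credential_headers(sample))  # [('demo', 'X-Api-Key')]
```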

How the store is selected, and how to change it, is under [Where secrets are stored](/docs/2026-07-28/tools/inspector/configuration#where-secrets-are-stored). This section covers the risks.

### The automatic plaintext fallback

> [!WARNING]
>
> On a host where the OS keychain cannot be reached (Linux without libsecret or a running Secret Service, a headless server or SSH session with no D-Bus session, Android/Termux), the Inspector **automatically** stores secrets in `~/.mcp-inspector/secrets.json`. You do not have to ask for it, and unless you supply a key that file is **unencrypted**.
>
> The only signs are a warning on stderr when the store is selected and a footer in the web client's settings dialogs.

Treat that as a risk, not just a configuration fact. The file is written with mode `0600`, which keeps out other non-root users and nothing else. To close it, do one of the following:

* get a keychain back (install libsecret and run a Secret Service such as `gnome-keyring`, or run inside a desktop session);
* encrypt the file with a generated key in `MCP_INSPECTOR_SECRET_KEY_FILE`;
* set `MCP_INSPECTOR_SECRET_STORE=memory` and re-enter secrets each session.
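For the encryption option, one way to generate a high-entropy key file is sketched below. The file holds the passphrase that encrypts the file store; the function name and the temporary demo location are hypothetical.

```python
import os
import secrets
import tempfile


def write_key_file(path):
    # O_EXCL fails if the file exists, so an existing key is never overwritten.
    # The mode is applied at creation, so the file is never more open than 0600.
    fd = os.open(path, os.O_WRONLY | os.O_CREAT | os.O_EXCL, 0o600)
    with os.fdopen(fd, "w") as f:
        f.write(secrets.token_hex(32))  # 256 random bits as 64 hex characters


# Hypothetical demo location; use a permanent path in practice.
key_path = os.path.join(tempfile.mkdtemp(), "inspector.key")
write_key_file(key_path)
print(f"export MCP_INSPECTOR_SECRET_KEY_FILE={key_path}")
```

Keep the key outside `~/.mcp-inspector`, so that a backup of the secrets file does not carry the key with it.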

### What the file store protects against

The file store exists for machines without a keychain, and it is weaker than one. Treat keeping secrets in it, **even encrypted**, as a moderate risk.

**Without a key (plaintext, mode `0600`):**

| Threat | Protected? |
| - | - |
| Other non-root users on the machine, while the mode holds | Yes |
| Root, and on a container host every member of the `docker` group | No |
| Anyone with a copy of the file: a backup, a snapshot, a synced home directory, a commit | No |
| Any program running as your user, including the stdio servers the Inspector starts | No |

**With a key (AES-256-GCM, key stretched with scrypt against a per-write random salt):**

| Threat | Protected? |
| - | - |
| The file leaking on its own (a backup, snapshot, copy or commit), provided the key is high-entropy and did not leak with it | Yes |
| Anyone who can read the key where it lives | No |
| Root on the host, or the `docker` group: they can read the file, the key, or the process memory holding decrypted values | No |
| Code running as the same user | No |
| A weak passphrase: anyone holding the file can guess it offline, and quickly, because the scrypt cost is kept low enough to re-derive the key on every save | No |

Where the key lives decides the second row. With `MCP_INSPECTOR_SECRET_KEY`, the key is in the Inspector's environment, readable through `/proc/<pid>/environ` by the same user or root, through `docker inspect` / `docker exec` for a container, and wherever you stored it for launching (a shell profile, an `.env` file, a Compose file). `MCP_INSPECTOR_SECRET_KEY_FILE` narrows that to whoever can read the key file, but the Inspector has to read it, so the same user can too. If the key sits beside the secrets file, in the same backup, volume or repository, encryption buys nothing.

In short, encryption turns "the file leaked" into "the file **and** the key leaked". It does not help against anyone who already has root, or the Inspector's own user, on the machine or in the container. When that is not acceptable, use a keychain or the memory store.
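The weak-passphrase case shows why the key's entropy matters even when only the file leaks. In this sketch an HMAC-SHA256 tag stands in for the AES-256-GCM authentication tag, and nothing is actually encrypted; the scrypt parameters, the salt size and the function names are assumptions, not the Inspector's values.

```python
import hashlib
import hmac
import os


def tag_for(passphrase, salt, data):
    # Hypothetical scrypt cost parameters.
    key = hashlib.scrypt(passphrase.encode(), salt=salt, n=2**14, r=8, p=1, dklen=32)
    return hmac.new(key, data, hashlib.sha256).digest()


def write_file(passphrase, data):
    salt = os.urandom(16)  # fresh per write, stored with the data
    return salt, data, tag_for(passphrase, salt, data)


def guess_offline(leaked, candidates):
    # The salt and tag are in the leaked file, so each guess is testable locally.
    salt, data, tag = leaked
    for candidate in candidates:
        if hmac.compare_digest(tag_for(candidate, salt, data), tag):
            return candidate
    return None


leaked = write_file("letmein", b"contents")
print(guess_offline(leaked, ["password", "letmein"]))  # letmein
```

The salt prevents precomputed tables, but it does not slow a targeted guess: each candidate costs one scrypt call. Only a key too large to enumerate defeats this loop.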

Two failure modes are deliberately loud rather than silent:

* If the key file is missing, unreadable or empty, if `MCP_INSPECTOR_SECRET_KEY_FILE` is set to an empty value, or if both key variables are set, the store **refuses to read or write** rather than falling back to plaintext.
* If the passphrase changes or is lost, the existing file can no longer be decrypted. The Inspector reads it as empty and **refuses to overwrite it**, so restore the passphrase, or delete the file and re-enter the values.
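The first of these rules amounts to a fail-closed key lookup, which can be sketched as follows. The function and exception names are hypothetical; trailing line breaks are removed from the key file, and setting both variables is an error when `MCP_INSPECTOR_SECRET_KEY` is non-blank.

```python
from pathlib import Path


class KeyConfigError(Exception):
    """Hypothetical: the store must refuse to read or write."""


def resolve_key(env):
    """Return the key, or None when no key is configured (plaintext)."""
    inline = env.get("MCP_INSPECTOR_SECRET_KEY")
    path = env.get("MCP_INSPECTOR_SECRET_KEY_FILE")
    if inline is not None and inline.strip() and path is not None:
        raise KeyConfigError("both key variables are set")
    if path is None:
        return inline or None
    if not path:
        raise KeyConfigError("MCP_INSPECTOR_SECRET_KEY_FILE is empty")
    try:
        key = Path(path).read_text().rstrip("\r\n")  # trailing line breaks are removed
    except (OSError, UnicodeError) as exc:
        raise KeyConfigError("key file is missing or unreadable") from exc
    if not key:
        raise KeyConfigError("key file is empty")
    return key
```

Once `MCP_INSPECTOR_SECRET_KEY_FILE` is set at all, no branch returns `None`, so a misconfigured key file cannot silently downgrade the store to plaintext.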

## Servers under test are untrusted input

The Inspector exists to connect to servers you have not vetted, so it treats what they send as hostile.

* **OAuth requests cannot be pointed at cloud metadata.** A server names the URLs used for OAuth discovery, registration, token exchange and revocation, so every Node client and the web backend send that traffic through a destination guard. It allows `http` and `https` only, and refuses link-local and metadata addresses: `169.254.0.0/16`, the metadata services outside it (`100.100.100.200`, `192.0.0.192`), their IPv4-mapped and NAT64 IPv6 forms, `fe80::/10` and `fd00:ec2::254`. Loopback, private (RFC 1918) and CGNAT addresses stay reachable, because local and LAN servers are legitimate targets. Each redirect hop is re-checked, a hop to another origin keeps only content-negotiation headers, and the address checked is the address connected to, so a DNS-rebinding name cannot change between the check and the connection. The same guard covers [Server Card](/docs/2026-07-28/tools/inspector/web#server-cards) and AI Catalog requests, which the web client sends through its backend. The one exception is the hosting checks' **CORS (this browser)** probe, which the page sends itself so that the browser's own CORS policy is what gets tested. The guard never covers the MCP endpoint you configured. Behind `HTTPS_PROXY` the proxy resolves hostnames, so keeping metadata out of reach is the proxy's job.
* **Terminal output is escaped.** The CLI, mcpdo and the TUI show control characters in anything a server sends (names, descriptions, results, resources and error messages) as visible escapes, so a server cannot drive your terminal with escape sequences.
* **MCP Apps stay inside their sandbox.** An app's frame is held to a policy built from the CSP grants it was approved for: if it starts to navigate away from the document the host loaded, the Inspector closes the relay, removes the frame and says why. An app's `tools/call` for a tool that the server does not list, or whose `_meta.ui.visibility` excludes `"app"`, is refused with JSON-RPC `-32602` before it reaches the server.
* **URL elicitations open only `http` and `https` URLs.** Any other scheme is refused, with the reason shown.
* **A Server Card is advisory.** Where a card disagrees with the live connection, the live value wins and the difference is shown. Plain HTTP and private hosts are allowed, because local and LAN servers are legitimate targets, but a card's `extensionsInfo` is used only when the card came over HTTPS from the remote URL's own origin with no cross-origin redirect. Inline catalog entries never qualify. Anything else is shown as untrusted and never acted on, and a card reached through a redirect names every origin it passed through.
* **Secrets a card asks for stay masked.** When you import from a card or a pasted `server.json`, a header or URL variable the remote declares secret is a masked field, and its value is masked in the URL and header preview. In the CLI, a value the card declares secret is masked in `--server-card` input errors and in the error envelope of any later failure, wherever it sits in the URL. The output of a successful method is not masked.
* **Imported `server.json` launches are reviewed first.** The web client shows the exact command and every environment-variable value before saving, flags runtime-control variables such as `NODE_OPTIONS` and `npm_config_registry`, and requires confirmation. A package with an invalid environment-variable name or unsafe tokens is rejected.
* **Server-sized work is bounded.** Schema patterns from a server are checked with a linear-time matcher under per-pattern and per-schema limits, and one beyond them is reported as unverified. Pretty-printing in the content viewer is capped, and a payload over 256 KiB is shown unformatted. The Network log caps the body it records for a streamed response, so a server streaming without end cannot exhaust the web backend's memory.
* **Credentials in the Network tab are masked, not removed.** The log keeps values as sent, and credential headers and bodies show as `••••••••` behind a **Reveal** toggle.
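One of these defenses, the OAuth destination guard, is compact enough to sketch. The blocked ranges come from the list above; the function names are hypothetical, and the sketch unwraps NAT64 forms under the well-known NAT64 prefix (`64:ff9b::/96`).

```python
import ipaddress
from urllib.parse import urlsplit

BLOCKED = [ipaddress.ip_network(n) for n in (
    "169.254.0.0/16", "100.100.100.200/32", "192.0.0.192/32",
    "fe80::/10", "fd00:ec2::254/128",
)]
NAT64 = ipaddress.ip_network("64:ff9b::/96")  # well-known NAT64 prefix


def is_blocked(text):
    addr = ipaddress.ip_address(text)
    if addr.version == 6:
        # Unwrap IPv6 forms that embed an IPv4 address.
        if addr.ipv4_mapped is not None:
            addr = addr.ipv4_mapped
        elif addr in NAT64:
            addr = ipaddress.IPv4Address(int(addr) & 0xFFFFFFFF)
    return any(addr in net for net in BLOCKED)


def vet_destination(url, resolve):
    """Return the address to connect to; call again for every redirect hop.

    `resolve` is a hypothetical callable mapping a hostname to one IP string.
    """
    parts = urlsplit(url)
    if parts.scheme not in ("http", "https"):
        raise ValueError("scheme refused")
    addr = resolve(parts.hostname)  # resolve once
    if is_blocked(addr):
        raise ValueError("destination refused")
    return addr  # connect to this address, never re-resolve the name
```

Note that `100.100.100.200` falls inside the CGNAT range (`100.64.0.0/10`), so it has to be blocked as a single address while its neighbors stay reachable.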

## stdio servers run as you

A stdio MCP server is a process the Inspector starts with your user's privileges, exactly as any MCP host would.

* **Environment:** the Inspector does not pass its own environment through. A stdio server gets a short allowlist (`HOME`, `LOGNAME`, `PATH`, `SHELL`, `TERM`, `USER` on macOS and Linux) plus its configured `env:`. So a key in `MCP_INSPECTOR_SECRET_KEY` is not handed to it directly.
* **But it is the same user.** A server can open `secrets.json` itself, read `oauth.json` and your catalog, and usually read the Inspector's environment through `/proc/<pid>/environ`. The environment allowlist is hygiene, not isolation.
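The environment rule can be sketched in a few lines. The allowlist is the macOS and Linux one above; the function name is hypothetical.

```python
ALLOWLIST = ("HOME", "LOGNAME", "PATH", "SHELL", "TERM", "USER")


def child_env(parent_env, configured_env):
    """Hypothetical: build the environment handed to a stdio server."""
    env = {k: parent_env[k] for k in ALLOWLIST if k in parent_env}
    env.update(configured_env)  # plus the configured env: values
    return env


parent = {"PATH": "/usr/bin", "MCP_INSPECTOR_SECRET_KEY": "k"}
print(child_env(parent, {"DEBUG": "1"}))  # {'PATH': '/usr/bin', 'DEBUG': '1'}
```

The key is absent from the result, but `HOME` is passed through and the child keeps your UID, so nothing here stops it from opening files under `~/.mcp-inspector`.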

Only connect stdio servers you would trust with these secrets. To isolate one you don't trust, wrap its command in a container, for example `docker run -i --rm --network none <image>` as the stdio command. The Inspector starts no local process for HTTP and SSE servers, so they need no process isolation.

## The mcpdo connection daemon

[mcpdo](/docs/2026-07-28/tools/inspector/mcpdo) keeps connections open between commands by handing them to a background daemon, `mcpdod`. It is started **automatically** the first time a command needs it (`mcpdo connect`, or any command against a connection). There is no separate "start the daemon" step to opt into. This section describes what that process exposes.

### How clients reach it, and who else can

| Platform | Endpoint |
| - | - |
| macOS / Linux | A Unix socket, `mcpdod.sock`, inside the daemon directory (default `~/.mcp-inspector`). |
| Windows | A named pipe, `\\.\pipe\mcp-conn-<hash>`, derived from the daemon directory. No directory permissions surround it, so the token is the guard. |

There is **no TCP port**, so nothing off the machine can reach the daemon. On Unix, the daemon directory is created with mode `0700` (or tightened to it if it already exists), must be owned by you, and must be a real directory rather than a symlink. The socket and lock file inside it are `0600`. Other non-root users therefore cannot reach the socket. Root, and any process running as you, can.
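One way to enforce those directory rules on Unix is sketched below. The function name is hypothetical, and checking through an open descriptor with `O_NOFOLLOW` is this example's choice of technique, not necessarily the daemon's.

```python
import os
import tempfile


def ensure_private_dir(path):
    try:
        os.mkdir(path, 0o700)
    except FileExistsError:
        pass  # may be a directory, a file or a symlink; checked below
    # Raises OSError if the final path component is a symlink or not a directory.
    fd = os.open(path, os.O_RDONLY | os.O_DIRECTORY | os.O_NOFOLLOW)
    try:
        if os.fstat(fd).st_uid != os.getuid():
            raise PermissionError(f"{path} is owned by another user")
        os.fchmod(fd, 0o700)  # tighten a directory that already existed
    finally:
        os.close(fd)


# Hypothetical demo location.
daemon_dir = os.path.join(tempfile.mkdtemp(), "daemon")
ensure_private_dir(daemon_dir)
```

Running the ownership check and the `chmod` on the same descriptor means both apply to the same directory, even if the path is swapped in between.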

The directory is chosen in this order: `MCP_INSPECTOR_DAEMON_DIR`, then `MCP_STORAGE_DIR`, then `~/.mcp-inspector`. A socket path longer than the platform's limit (about 104 bytes on macOS, 108 on Linux) is refused up front with an error naming the variable to shorten.
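A minimal sketch of that lookup and length check, with a hypothetical function name and error message.

```python
import os


def socket_path(env, platform):
    # First variable that is set wins; otherwise fall back to the home directory.
    for source in ("MCP_INSPECTOR_DAEMON_DIR", "MCP_STORAGE_DIR"):
        if env.get(source):
            directory = env[source]
            break
    else:
        source = "HOME"
        directory = os.path.join(env["HOME"], ".mcp-inspector")
    path = os.path.join(directory, "mcpdod.sock")
    limit = 104 if platform == "darwin" else 108
    # The limit is in bytes, not characters.
    if len(os.fsencode(path)) > limit:
        raise ValueError(f"socket path too long; shorten {source}")
    return path


print(socket_path({"HOME": "/home/me"}, "linux"))
# /home/me/.mcp-inspector/mcpdod.sock
```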

### How it authenticates commands

Every request must carry a bearer token. There is no unauthenticated request path.

* **Shared mode (the default):** the `mcpdo` command that starts the daemon generates a random 256-bit token and passes it to the daemon in its environment. The daemon publishes it to `mcpdod.token` (mode `0600`) in the daemon directory, so that any `mcpdo` command run by the same user can read it. Filesystem permissions on that file are the trust boundary, and it is the same boundary the socket has: your user and root.
* **Private mode:** `eval "$(mcpdo private)"` creates a fresh `0700` directory under `$TMPDIR/mcp-conn-<uid>/` and exports `MCP_INSPECTOR_DAEMON_DIR` and `MCP_INSPECTOR_DAEMON_TOKEN` into that shell, so the shell gets its own daemon and its own connections. The parent `mcp-conn-<uid>` directory is checked for ownership and symlinks before use, because `$TMPDIR` can be shared.

Tokens are compared in constant time. A request line larger than 1 MiB is rejected. A command presenting the wrong token to a live daemon fails loudly. It never replaces that daemon.

The check runs both ways. Before sending anything, every `mcpdo` command makes the daemon prove it holds the same token (a `hello` challenge on each connection), so a process impersonating the daemon on its socket or pipe receives no credentials. A daemon from another Inspector release is refused with `daemon_version_mismatch`; stop it with `mcpdo daemon stop`. A daemon from a release that predates the challenge fails the check with `daemon_unverified`. `mcpdo daemon stop` cannot reach such a daemon either, so end it with `pkill mcpdod` (Task Manager on Windows).

> [!NOTE]
>
> Private mode separates connections and daemon state between shells. It is
> **not** a security boundary against other processes running as your user:
> anything with your UID that learns the daemon directory can read its token.
> For a hard boundary, use a separate user account or a container.

### What it holds in memory

For as long as it runs, the daemon holds, for each open connection:

* the live MCP connection, and for stdio servers the child process, started with the daemon as its parent;
* the connection's resolved configuration, including stdio `env:` values pulled from the secret store;
* the OAuth tokens in use for HTTP connections, which it also re-reads from the store to re-dial a dropped transport;
* any elicitation a non-interactive command left parked, until it is answered or expires after 10 minutes.

The daemon is started with the environment of the `mcpdo` command that spawned it. It inherits that shell's variables (including `MCP_INSPECTOR_SECRET_KEY`, if set there, and its own IPC token in `MCP_INSPECTOR_DAEMON_TOKEN`) and keeps them for its whole lifetime, even after you change them in your shell. stdio servers it starts still receive only the allowlist above plus their `env:`, snapshotted from the shell that ran `mcpdo connect`.

On a keychain-less host, mcpdo never uses the memory store as its automatic fallback. Its front-end commands and the daemon are separate processes, so a per-process store could not carry a token from one to the other. mcpdo uses the **shared `secrets.json` file** instead, with the same plaintext-unless-keyed caveat as above. `MCP_INSPECTOR_SECRET_STORE=memory` set explicitly still wins. mcpdo prints the store warning once per `connect` rather than on every command.
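Putting together the cases described on this page, the store choice can be approximated as below. The function, its parameters and the returned labels are hypothetical, and only the `memory` value of `MCP_INSPECTOR_SECRET_STORE` is modeled.

```python
def pick_store(env, has_keychain, container_without_volume, is_mcpdo):
    """Hypothetical model of secret store selection."""
    if env.get("MCP_INSPECTOR_SECRET_STORE") == "memory":
        return "memory"  # an explicit choice wins, even for mcpdo
    if has_keychain:
        return "keychain"
    if container_without_volume and not is_mcpdo:
        return "memory"  # automatic fallback, never used by mcpdo
    return "file"  # secrets.json, plaintext unless a key is supplied


print(pick_store({}, False, True, is_mcpdo=False))  # memory
print(pick_store({}, False, True, is_mcpdo=True))   # file
```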

### Lifetime

* **Start:** on the first command that needs it. If two commands try to start it at once, an `O_EXCL` lock (`mcpdod.lock`) lets exactly one win. A lock left by a dead daemon is reclaimed, and a live daemon is never taken over.
* **Stop:** `mcpdo daemon stop`, or `SIGINT` / `SIGTERM`. It also exits by itself about **60 seconds after its last connection closes**. There is no maximum lifetime: while any connection is open, the daemon stays up.
* **On a clean stop:** new work is refused, in-flight requests get a short grace period, every connection is closed, and the socket, token file and lock are removed.
* **On a crash:** every connection it held is gone, and stdio servers lose their stdin, which normally ends them. Stored OAuth tokens and secrets are unaffected. The next `mcpdo` command starts a fresh daemon, which clears the stale socket, reclaims the lock and writes a new token. Connections must be re-established with `mcpdo connect`.
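The start and crash-recovery behavior rests on an `O_EXCL` pid lock. A simplified sketch for Unix follows; the function names are hypothetical, and the `pid_alive` check is the sketch's own.

```python
import contextlib
import os
import tempfile


def pid_alive(pid):
    try:
        os.kill(pid, 0)  # signal 0 only checks that the process exists
    except ProcessLookupError:
        return False
    except PermissionError:
        return True  # exists, but belongs to another user
    return True


def try_lock(path):
    for _ in range(2):  # the second pass retries after reclaiming a stale lock
        try:
            fd = os.open(path, os.O_WRONLY | os.O_CREAT | os.O_EXCL, 0o600)
        except FileExistsError:
            try:
                with open(path) as f:
                    holder = f.read().strip()
            except FileNotFoundError:
                continue  # released in the meantime
            # An empty file may be a winner that has not written its pid yet.
            if not holder.isdigit() or pid_alive(int(holder)):
                return False
            with contextlib.suppress(FileNotFoundError):
                os.unlink(path)  # holder is dead: reclaim
            continue
        with os.fdopen(fd, "w") as f:
            f.write(str(os.getpid()))
        return True
    return False


lock = os.path.join(tempfile.mkdtemp(), "mcpdod.lock")  # hypothetical location
first, second = try_lock(lock), try_lock(lock)
print(first, second)  # True False
```

The create step is atomic, but this simplified reclaim step is not: two processes that see the same stale lock can race, and a reused pid looks alive. A production lock needs extra handling for both cases.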

Find a stray daemon with `pgrep mcpdod`. It sets its process title to `mcpdod`.

### What it writes to disk

These files all live in the daemon directory, which is `0700`:

| File | Mode | Contents |
| - | - | - |
| `mcpdod.sock` | `0600` | The IPC socket (Unix only). |
| `mcpdod.lock` | `0600` | The single-instance lock, holding the daemon's pid. |
| `mcpdod.token` | `0600` | The IPC bearer token. Written at start, removed at clean shutdown. |
| `mcpdod.log` | `0600` | The daemon's stderr, recreated on each start. Startup failures and the secret-store warning land here. |

The daemon writes OAuth state and secrets through the same `oauth.json` and secret store as the other clients, so everything under [Secret storage](#secret-storage) applies to it unchanged.