# TUI client
Source: https://modelcontextprotocol.io/docs/2026-07-28/tools/inspector/tui

The terminal MCP Inspector: navigation, tabs, and keyboard reference

The TUI is the Inspector's terminal interface, with the same interactive exploration of tools, resources, and prompts as the web client. Use it on a remote host over SSH, in a locked-down environment, or when you prefer to stay in the terminal.

```bash
npx @modelcontextprotocol/inspector --tui node build/index.js   # with an ad-hoc stdio server
```

![](https://mintcdn.com/mcp/gk28X8wi_tbRYzej/images/inspector/tui-tools.png?fit=max\&auto=format\&n=gk28X8wi_tbRYzej\&q=85\&s=5d11d64f4b98df8c26e7ac048f38576f)

The TUI connected to a server, on the Tools tab, showing a tool's input schema.

## Choosing servers

Unlike the CLI, the TUI has no `--server <name>` flag for picking one entry. It loads every server from a catalog or config file and lets you pick from an on-screen list:

```bash
mcp-inspector --tui --catalog mcp.json   # writable catalog, seeded empty if missing
mcp-inspector --tui --config mcp.json    # read-only session, errors if absent
```

With neither `--catalog` nor `--config`, and no [ad-hoc target](/docs/2026-07-28/tools/inspector/configuration#ad-hoc-targets), it uses the default writable catalog `~/.mcp-inspector/mcp.json`. See [Configuration and flags](/docs/2026-07-28/tools/inspector/configuration).
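
As a minimal sketch, the following writes a two-server catalog so the on-screen list has something to pick from. The `mcpServers` layout and the `command`, `args`, `type`, and `url` fields are assumptions, and the server names and URL are hypothetical, so check the configuration page for the exact schema.

```bash
# Use a fresh temporary directory so no existing mcp.json is overwritten.
catalog="$(mktemp -d)/mcp.json"

# Assumption: this layout and these field names. Server names and URL are hypothetical.
cat > "$catalog" <<'EOF'
{
  "mcpServers": {
    "local-demo": { "command": "node", "args": ["build/index.js"] },
    "remote-demo": { "type": "streamable-http", "url": "https://mcp.example.com/mcp" }
  }
}
EOF

# Print the command that would open this catalog in the TUI.
echo "mcp-inspector --tui --catalog $catalog"
```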

The TUI also takes the [shared server-selection flags](/docs/2026-07-28/tools/inspector/configuration#shared-server-selection-flags) (`--server-url`, `--transport`, `--header`, `-e`, `--cwd`) plus `--protocol-era` for an ad-hoc server, and the [OAuth client flags](/docs/2026-07-28/tools/inspector/configuration#cli-and-tui-oauth-client-flags) (`--client-id`, `--client-secret`, `--client-metadata-url`, `--client-config`, `--callback-url`).
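
A short sketch of how these flags might combine for one ad-hoc HTTP server. The `tui_remote` helper is hypothetical, and it assumes that `--transport` accepts `http` and that `--header` takes a `"Name: value"` string.

```bash
# Hypothetical helper: open the TUI against a single ad-hoc HTTP server.
# Assumptions: "http" is a valid --transport value; --header takes "Name: value".
tui_remote() {
  url=$1
  token=$2
  mcp-inspector --tui \
    --server-url "$url" \
    --transport http \
    --header "Authorization: Bearer $token"
}
```

For example, `tui_remote https://mcp.example.com/mcp "$TOKEN"` (a hypothetical URL and variable) skips the catalog entirely.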

## Tabs

| Tab | Key | What it shows |
| - | - | - |
| **Info** | `i` | Server configuration (credential headers and URL query tokens masked), name, version, and instructions, plus the roots the client advertises (press `e` to edit them). |
| **Auth** | `a` | OAuth state for the selected HTTP or SSE server, including the access token's decoded claims, a **Clear OAuth State** action (`s`, which also disconnects a live connection), and a **Use DPoP** toggle (`x`). |
| **Resources** | `r` | Browse and read resources. |
| **Subscriptions** | `u` | Subscribe to and unsubscribe from resources (servers that support resource subscriptions). |
| **Prompts** | `m` | List prompts and render them with arguments. |
| **Skills** | `k` | List a server's skills and verify their digests and frontmatter (servers that declare the skills extension). |
| **Tools** | `t` | View tools and execute them with form-like inputs. |
| **Tasks** | `s` | List tasks, fetch their results, cancel them, and clear finished ones (servers that support Tasks). |
| **Events** | `e` | List a server's event types, subscribe by poll or push, and read each subscription's status and occurrence log (servers that offer the Events extension). |
| **Protocol** | `p` | JSON-RPC request/response/notification history. |
| **Network** | `n` | HTTP traffic for SSE and [Streamable HTTP](/specification/2026-07-28/basic/transports) servers. |
| **Console** | `o` | `stderr` from a connected stdio server process. |

The accelerators avoid collisions rather than always taking the first letter: **P**rotocol takes `p` so Pro**m**pts takes `m`, and **C**onsole takes `o` because `c` is the global Connect action. Ta**s**ks takes `s`, its only free letter, so Subscriptions takes `u` and Skills takes `k`. Two letters are also local actions: `s` clears OAuth state while the Auth pane is focused, and `e` edits roots while the Info pane is focused, so neither switches tabs there. `c` refreshes the Server Card while the Info pane of a connected server is focused; it connects only a disconnected server, so the two never collide.
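
One way to read these rules is as a lookup in which pane-local actions win over global ones. The sketch below models only `s`, `e`, and `c`; the `resolve_key` function and its pane and state labels are hypothetical, it is not the Inspector's own code, and it assumes the connected server supports Tasks and Events.

```bash
# Hypothetical model of key precedence: resolve_key KEY FOCUSED_PANE STATE
# Assumption: a connected server supports Tasks and Events.
resolve_key() {
  case "$1:$2:$3" in
    # Pane-local actions are listed first, so they take priority.
    s:auth:*)         echo "clear OAuth state" ;;
    e:info:*)         echo "edit roots" ;;
    c:info:connected) echo "refresh Server Card" ;;
    # Global actions apply only when no local action matched.
    c:*:disconnected) echo "connect" ;;
    s:*:connected)    echo "switch to Tasks" ;;
    e:*:connected)    echo "switch to Events" ;;
    *)                echo "not modeled" ;;
  esac
}

resolve_key s auth connected      # prints: clear OAuth state
resolve_key s tools connected     # prints: switch to Tasks
resolve_key c info disconnected   # prints: connect
```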

For a connected HTTP or SSE server, the Info tab also shows the server's [Server Card](/docs/2026-07-28/tools/inspector/web#the-card-of-a-connected-server): its source, the trust of each `extensionsInfo` entry, and every difference from the live connection. The Network tab labels Server Card and AI Catalog requests `DISC`.

Auth, Network, and Console appear only for the transports they apply to; Subscriptions, Skills, Tasks, and Events appear only once a connected server supports them. Events also needs a modern-era connection (set `protocolEra: "modern"` on the server's entry), since the extension exists only on the 2026-07-28 protocol and later.
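
These visibility rules can be sketched as a small function that lists the conditional tabs for a connected server. The function name and the capability labels are assumptions made for illustration.

```bash
# Hypothetical sketch: optional_tabs TRANSPORT ERA [CAPABILITY...]
# Assumption: the capability labels are illustrative only.
optional_tabs() {
  transport=$1
  era=$2
  shift 2

  # Transport-dependent tabs.
  case "$transport" in
    http|sse) tabs="Auth Network" ;;
    stdio)    tabs="Console" ;;
    *)        tabs="" ;;
  esac

  # Capability-dependent tabs; Events additionally requires a modern-era connection.
  for cap in "$@"; do
    case "$cap" in
      subscriptions) tabs="$tabs Subscriptions" ;;
      skills)        tabs="$tabs Skills" ;;
      tasks)         tabs="$tabs Tasks" ;;
      events)        if [ "$era" = modern ]; then tabs="$tabs Events"; fi ;;
    esac
  done

  echo "$tabs"
}

optional_tabs http modern tasks events   # prints: Auth Network Tasks Events
optional_tabs stdio legacy events        # prints: Console
```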

The TUI escapes terminal control characters as visible text in everything it shows from a server (names, descriptions, results, resources, error messages), so a server can't rewrite your terminal.
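
To see the kind of input this guards against, here is a minimal sketch with a hypothetical tool description. It uses `cat -v` as a stand-in for the escaping step; the notation the TUI itself prints may differ.

```bash
# Hypothetical hostile description: ESC [ 2 J tells a terminal to clear the screen.
description=$(printf 'Adds two numbers\033[2J')

# Stand-in technique: cat -v renders the ESC byte as the visible text ^[.
escaped=$(printf '%s' "$description" | cat -v)

printf '%s\n' "$escaped"   # prints: Adds two numbers^[[2J
```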

## Tools and forms

**Enter** on a tool opens a form built from its input schema. An array-of-choices argument (`type: "array"` with `items.enum`) is a multi-select: press **Enter** to open it, **Up**/**Down** to move, **Space** to toggle each value, and **Enter** to save. Its `minItems` and `maxItems` are shown while you edit and checked before the call is sent.
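
A sketch of an input schema that fits this shape, along with the kind of count check that `minItems` and `maxItems` imply. The `labels` argument, its values, and the `check_count` helper are all hypothetical.

```bash
# Hypothetical input schema with an array-of-choices argument.
schema='{
  "type": "object",
  "properties": {
    "labels": {
      "type": "array",
      "items": { "type": "string", "enum": ["bug", "docs", "perf"] },
      "minItems": 1,
      "maxItems": 2
    }
  }
}'
printf '%s\n' "$schema"

# Hypothetical check: check_count MIN MAX [SELECTED...]
# Compares the number of selected values against the inclusive bounds.
check_count() {
  min=$1
  max=$2
  shift 2
  if [ "$#" -ge "$min" ] && [ "$#" -le "$max" ]; then
    echo "ok"
  else
    echo "pick $min to $max values"
  fi
}

check_count 1 2 bug docs        # prints: ok
check_count 1 2 bug docs perf   # prints: pick 1 to 2 values
```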

A tool whose schema has a portability problem is flagged in the list (red `!` for a construct that a shipping client refuses, yellow `?` for one that clients handle inconsistently), and the details pane lists each finding with a suggested fix.

## Sampling and elicitation requests

The TUI advertises `sampling` and both elicitation modes (`form` and `url`). A server request that arrives while a call is in flight opens a full-screen dialog, one request at a time:

* **Sampling** (`sampling/createMessage`) shows the messages, system prompt, and token budget above a response form (text, model, stop reason). Submitting the form approves the request.
* **Form elicitation** renders the requested schema with the same form as a tool, multi-select fields included. Submitting the form accepts the request.
* **URL elicitation** shows the message and URL: `o` opens the URL in the browser (http and https only), **Enter** reports it done, `d` declines, and **Esc** cancels.

In a sampling or form dialog, **Esc** opens a one-line prompt (`r` rejects a sampling request; `d` declines or `c` cancels an elicitation), and any other key returns to the form without losing what you typed.
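
As a rough sketch, the form elicitation choices map onto three outcomes. This assumes a result shaped as an `action` of `accept`, `decline`, or `cancel`, with `content` only on accept; the `elicitation_result` function and the sample field are hypothetical.

```bash
# Hypothetical mapping from a form dialog choice to a result payload.
# Assumption: the action/content shape shown here.
elicitation_result() {
  case "$1" in
    submit) printf '{"action":"accept","content":%s}\n' "$2" ;;  # form submitted
    d)      echo '{"action":"decline"}' ;;                       # Esc, then d
    c)      echo '{"action":"cancel"}' ;;                        # Esc, then c
    *)      echo "back to the form" ;;                           # Esc, then any other key
  esac
}

elicitation_result submit '{"name":"demo"}'   # prints: {"action":"accept","content":{"name":"demo"}}
elicitation_result d                          # prints: {"action":"decline"}
```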

## Navigation

| Key | Action |
| - | - |
| `Tab` / `Shift+Tab` | Move focus: server list → tab bar → list → details |
| `Left` / `Right` arrows (tab bar focused), or a tab's letter | Switch tabs |
| `Up` / `Down` arrows | Select a server, move through a list, or scroll details, depending on which pane has focus |
| `Enter` | Select an item, execute a tool, or fetch a resource |
| `c` | Connect to the selected server |
| `d` | Disconnect |
| `/` | Filter the current list (`Enter` keeps the filter, `Esc` clears it) |
| `+` | Open the details pane full screen |
| `y` / `w` | In a details dialog: copy the value, or save it to a file (`w` also saves a tool's result) |
| `?` | Show or hide the keybinding help |
| `Esc` or `Ctrl+C` | Exit (`Esc` closes an open dialog first) |

Press **`?`** whenever no dialog is open for the full keybinding reference, including the keys specific to the active tab.

## Authorizing an HTTP server

1. Select an HTTP or SSE server and press **`c`** to connect.
2. If the server requires authorization, the TUI starts OAuth automatically and opens the authorization URL in a browser.
3. When the browser redirect lands on the TUI's loopback listener, the connection finishes on its own, with no second **`c`**.
4. Use the **Auth** tab to inspect or clear the resulting OAuth state. The tab shows the access token's decoded claims (issuer, audience, subject, scopes, issued-at, and expiry relative to now; the signature isn't verified) or, for an opaque token, the `scope` and `expires_in` from the token response. Clearing also revokes the grant if the authorization server advertises a revocation endpoint; set `oauth.revokeOnClear: false` on the server entry to skip that.
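
Decoding claims without verifying the signature amounts to base64url-decoding the token's middle segment. A minimal sketch, assuming the access token is a JWT and that `base64 -d` is available; the `decode_claims` helper and the sample token are hypothetical.

```bash
# Hypothetical helper: print a JWT's payload. This does NOT verify the signature.
decode_claims() {
  # Take the second dot-separated segment and convert base64url to base64.
  payload=$(printf '%s' "$1" | cut -d. -f2 | tr '_-' '/+')
  # JWT segments omit padding, so restore it to a multiple of four characters.
  case $((${#payload} % 4)) in
    2) payload="${payload}==" ;;
    3) payload="${payload}=" ;;
  esac
  printf '%s\n' "$payload" | base64 -d
  echo
}

# Build a hypothetical token with placeholder header and signature segments.
claims='{"sub":"demo-user","scope":"read"}'
token="header.$(printf '%s' "$claims" | base64 | tr '/+' '_-' | tr -d '=\n').signature"

decode_claims "$token"   # prints: {"sub":"demo-user","scope":"read"}
```

Because anyone can produce a payload like this, decoded claims are useful for debugging but prove nothing about who issued the token.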

Press **`x`** on the Auth tab to toggle **Use DPoP** for the selected server, which sender-constrains its tokens with [DPoP](https://datatracker.ietf.org/doc/html/rfc9449). It starts from the entry's `oauth.dpop` setting, applies on the next connect, and lasts for this session only (the catalog isn't written).
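
To start every session with DPoP on, set it in the catalog instead of toggling it. A sketch, assuming the dotted names map to a nested `oauth` object with boolean values and that the catalog uses an `mcpServers` layout; the server name and URL are hypothetical.

```bash
# Use a fresh temporary directory so no existing catalog is overwritten.
dpop_catalog="$(mktemp -d)/mcp.json"

# Assumptions: oauth.dpop and oauth.revokeOnClear are booleans in a nested object,
# and the surrounding layout is as shown. Server name and URL are hypothetical.
cat > "$dpop_catalog" <<'EOF'
{
  "mcpServers": {
    "secured-demo": {
      "type": "streamable-http",
      "url": "https://mcp.example.com/mcp",
      "oauth": { "dpop": true, "revokeOnClear": false }
    }
  }
}
EOF

# Print the command that would open this catalog read-only.
echo "mcp-inspector --tui --config $dpop_catalog"
```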

The TUI's callback listener defaults to `http://127.0.0.1:6276/oauth/callback`. The port is fixed on purpose: a pre-registered (static) OAuth client, a [Client ID Metadata Document (CIMD)](/specification/2026-07-28/basic/authorization/client-registration#client-id-metadata-documents), and an enterprise-managed IdP all need a redirect URI known in advance. Register that URI once and it works across sessions. If the TUI runs on a remote host and your browser is on another machine, forward the callback port so the redirect reaches this listener; see [Callback URLs](/docs/2026-07-28/tools/inspector/authorization#callback-urls).
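
One way to forward the port is an SSH local forward, run on the machine that has the browser. A minimal sketch, assuming the default port and an OpenSSH client; the `forward_callback` helper is hypothetical.

```bash
# Hypothetical helper: run this on the machine with the browser.
# -L sends local port 6276 to 127.0.0.1:6276 on the remote host, where the TUI listens.
# -N opens no remote shell; the command stays in the foreground until you stop it.
forward_callback() {
  ssh -N -L 6276:127.0.0.1:6276 "$1"
}
```

With `forward_callback user@remote-host` (a hypothetical destination) running, open the authorization URL in your local browser and the redirect travels through the tunnel.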

The trade-off is that only one TUI OAuth flow can hold the port at a time; a second concurrent flow fails with `EADDRINUSE`. To override the callback URL, pass `--callback-url` or set `MCP_OAUTH_CALLBACK_URL`. Use a different fixed port per instance, or use `http://127.0.0.1:0/oauth/callback` for an OS-assigned ephemeral port when your authorization server registers redirect URIs dynamically.
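
A small sketch of giving each instance its own callback port through the environment variable. The `tui_on_port` helper is hypothetical.

```bash
# Hypothetical helper: tui_on_port PORT [extra inspector arguments...]
# The variable is set only for this one invocation.
tui_on_port() {
  port=$1
  shift
  MCP_OAUTH_CALLBACK_URL="http://127.0.0.1:${port}/oauth/callback" \
    mcp-inspector --tui "$@"
}
```

For example, `tui_on_port 6280 --catalog mcp.json` uses a second fixed port (6280 is an arbitrary choice that you would also have to register), while `tui_on_port 0 --catalog mcp.json` asks the OS for an ephemeral one.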

> [!WARNING]
>
> Redirect URIs must match **exactly** what you registered. `localhost` and
> `127.0.0.1` are different URIs as far as an authorization server is concerned.

Per-server OAuth fields in the catalog (static client ID and secret, scopes, the enterprise-managed flag) are applied automatically. Install-wide settings (CIMD, enterprise IdP) come from `~/.mcp-inspector/storage/client.json`, the same file the web client's **Client Settings** dialog writes. To use a different file, pass `--client-config` or set `MCP_CLIENT_CONFIG_PATH`.
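
As a sketch of switching between several client settings files, the helper below picks one by name. The `tui_with_profile` function and the `~/inspector-profiles` directory are hypothetical, not locations the Inspector defines.

```bash
# Hypothetical helper: tui_with_profile NAME [extra inspector arguments...]
# Assumption: you keep one client settings file per name in ~/inspector-profiles.
tui_with_profile() {
  file="$HOME/inspector-profiles/$1.json"
  shift
  # Fail early if the named file does not exist.
  if [ ! -f "$file" ]; then
    echo "No client config at $file" >&2
    return 1
  fi
  mcp-inspector --tui --client-config "$file" "$@"
}
```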

See [Authorization](/docs/2026-07-28/tools/inspector/authorization) for the full picture.

![](https://mintcdn.com/mcp/gk28X8wi_tbRYzej/images/inspector/tui-auth.png?fit=max\&auto=format\&n=gk28X8wi_tbRYzej\&q=85\&s=2e5ef574e80e81c4b49fa2ef0eac0528)

The Auth tab. It shows the same OAuth fields as the web client's Connection Info or, before any authorization has happened, says there is no OAuth information yet.

## Requirements

The TUI needs a real TTY with raw-mode support. It will not run usefully in a headless CI job; use the [CLI](/docs/2026-07-28/tools/inspector/cli) there.
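
If a wrapper script might run in both settings, it can check for a terminal before launching. A minimal sketch; the `run_tui` helper is hypothetical, and it tests only whether stdin and stdout are terminals, not whether raw mode is supported.

```bash
# Hypothetical wrapper: start the TUI only when stdin (0) and stdout (1) are terminals.
run_tui() {
  if [ -t 0 ] && [ -t 1 ]; then
    mcp-inspector --tui "$@"
  else
    echo "No TTY detected; use the CLI instead." >&2
    return 1
  fi
}
```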