# Web client
Source: https://modelcontextprotocol.io/docs/2026-07-28/tools/inspector/web

A tab-by-tab walkthrough of the graphical MCP Inspector

The web client is the Inspector's richest surface: a single-page app backed by a small Node server that owns the actual MCP connections. It is the default mode, so `npx @modelcontextprotocol/inspector` with no mode flag lands here.

```bash theme={null}
npx @modelcontextprotocol/inspector                       # empty, add servers in the UI
npx @modelcontextprotocol/inspector node build/index.js   # with an ad-hoc stdio server
npx @modelcontextprotocol/inspector --catalog ./mcp.json  # with a catalog file
```

## The session token

The Node server behind the web client guards every `/api/*` route with a per-launch token, because it can spawn processes on your machine. The launcher prints a URL containing that token: **open that URL**, and don't type `localhost:6274` from memory.

The browser recovers the token from three places, in priority order:

1. `window.__INSPECTOR_API_TOKEN__`, injected into `index.html` on every page load. This is what makes a bare-URL reload or a bookmark keep working.
2. A `?MCP_INSPECTOR_API_TOKEN=...` query string, the form used in that printed URL.
3. `sessionStorage`, as a backstop.

Set the `MCP_INSPECTOR_API_TOKEN` environment variable to pin a known token (useful for scripted launches), or set `DANGEROUSLY_OMIT_AUTH=true` to disable the check entirely, but only on a machine where nothing else can reach the port. Both are described under [Web backend environment variables](/docs/2026-07-28/tools/inspector/configuration#web-backend-environment-variables). What the token does and does not protect is described under [Security](/docs/2026-07-28/tools/inspector/security#the-web-backend-and-its-api-token).
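
Pinning the token lets a script build the URL itself instead of scraping it from the launcher's output. A minimal sketch, using the default port `6274` and a token from `openssl rand -hex 24`; `new_token`, `inspector_url`, and `launch_inspector` are hypothetical helper names.

```bash theme={null}
# Hypothetical helper: 24 random bytes as 48 hex characters.
new_token() {
  openssl rand -hex 24
}

# Hypothetical helper: the query-string form of the URL, on the default port.
inspector_url() {
  printf 'http://127.0.0.1:6274/?MCP_INSPECTOR_API_TOKEN=%s\n' "$1"
}

# Hypothetical helper: start the web client with the token pinned for this process only.
launch_inspector() {
  MCP_INSPECTOR_API_TOKEN=$1 npx @modelcontextprotocol/inspector
}

token=$(new_token)
inspector_url "$token"
# launch_inspector "$token"   # uncomment to start the Inspector with this token
```

Generating a fresh token per run, rather than committing one, keeps the per-launch property the default gives you.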

## Dev mode

`--dev` is a **web-only** flag. It runs the Vite dev server instead of serving the pre-built bundle, which matters if you're working on the Inspector itself:

```bash theme={null}
mcp-inspector --web --dev
```

Without `--dev`, `--web` serves a built bundle. The published package always ships that bundle; a fresh source checkout doesn't have it, so the runner builds it on demand the first time you launch.

## The tab bar

| Tab | Shown when | What it does |
| - | - | - |
| **Servers** | Always | The server list: add, edit, import, connect, and open per-server settings. |
| **Apps** | The server exposes MCP App tools | Renders a tool's UI in a sandboxed frame. |
| **Tools** | `tools` capability | Browse schemas, fill arguments, call, inspect results. |
| **Prompts** | `prompts` capability | List prompts, supply arguments, preview generated messages. |
| **Resources** | `resources` capability | Browse, read, and subscribe to resources. |
| **Skills** | The server declares the Skills extension (SEP-2640), in either era | Browse and fetch the server's skills. |
| **Events** | A modern-era connection to a server that declares the Events extension | Subscribe to the server's event types and watch occurrences arrive. |
| **Tasks** | `capabilities.tasks` (legacy era) or the tasks extension (modern era) | Track long-running tool calls. |
| **Logs** | `logging` capability | Server `notifications/message` output, plus the era-appropriate level control. |
| **Protocol** | Always | The JSON-RPC transcript: requests, responses, notifications. |
| **Network** | HTTP / SSE servers | The raw HTTP view: status, headers, bodies. |
| **Console** | stdio servers | The server process's `stderr`. |

**Network** and **Console** never appear together. Legacy and modern eras are described in [Protocol eras](/docs/2026-07-28/tools/inspector/protocol-eras).

![](https://mintcdn.com/mcp/gk28X8wi_tbRYzej/images/inspector/web-tab-bar.png?fit=max\&auto=format\&n=gk28X8wi_tbRYzej\&q=85\&s=04bb61c4a45ff12e8337c701e195c386)

The tab bar on a connected server. Which tabs appear depends on the capabilities the server reported.

### The monitoring sidebar

**Tasks**, **Logs**, **Protocol**, **Network**, and **Console** form a *monitor group*. Pin the group and its tabs move from the tab bar into a resizable right-hand column, so you can watch traffic while working in Tools or Resources. Drag the column's edge to resize it, from 480 to 720 pixels wide; the upper bound shrinks on narrower windows so the main area keeps at least 768 pixels. The column width and the selected monitor tab persist across reloads.
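
Those limits amount to a clamp whose upper bound depends on the window. A sketch of the arithmetic, where the second argument is the width that the sidebar and the main area share, for widths of at least 480 + 768 = 1248 pixels, where both limits fit; `sidebar_width` is a hypothetical name, not the Inspector's code.

```bash theme={null}
# Hypothetical helper: sidebar_width <requested px> <shared px>
sidebar_width() {
  local want=$1 max=$(($2 - 768))          # leave 768 px for the main area
  if ((max > 720)); then max=720; fi       # hard upper bound
  if ((want > max)); then want=$max; fi
  if ((want < 480)); then want=480; fi     # lower bound
  echo "$want"
}

sidebar_width 720 1920   # 720
sidebar_width 720 1400   # 632
sidebar_width 300 1920   # 480
```

The full 720 pixels needs a shared width of at least 720 + 768 = 1488 pixels.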

In the sidebar each panel keeps a compact filter in its header and moves its sort, **Refresh**, **Clear** and **Export** actions into a **More actions** overflow menu.

![](https://mintcdn.com/mcp/pUebPdrb6PY5_mfH/images/inspector/web-monitor-sidebar.png?fit=max\&auto=format\&n=pUebPdrb6PY5_mfH\&q=85\&s=2ced9eeefa020be53fe4fe957b7d07c6)

The monitoring sidebar pinned beside the Tools screen and dragged to its full width, with the tool call's request and response expanded in the Protocol stream.

## Active sessions

The web backend holds each connection open as a session, and a session can outlive the tab that opened it. When a tab closes or reloads, the backend keeps the session for 60 seconds, so that a reload or an OAuth redirect can pick it back up, and then closes it, ending a stdio server process with it. **Active Sessions** lists every session the backend holds, from every tab, so you can find one that outlived its tab, or one whose server crashed, and end it without restarting the Inspector.

Open it with the **Active sessions** button in the header, just left of **Client settings**.

![](https://mintcdn.com/mcp/wLu3KAa2YGoA7yJe/images/inspector/web-active-sessions-button.png?fit=max\&auto=format\&n=wLu3KAa2YGoA7yJe\&q=85\&s=5291d737091f15eccad9ada04689ba75)

The Active sessions button, the network icon in the header beside the Client settings button.

Each row shows the server and its session ID, the transport, the status, when the session was created, when a tab was last attached to it (`now`, or `never`), and how many events are queued for a tab to collect.

| Status | Meaning |
| - | - |
| **This tab** | The session this tab is using. It also shows **Attached**. |
| **Attached** | A tab is connected to the session now. |
| **Detached** | No tab is attached. Events queue until a tab reattaches or the backend closes the session. |
| **Closed** | The session's transport has died, such as a stdio server process that exited or crashed. |

![](https://mintcdn.com/mcp/wLu3KAa2YGoA7yJe/images/inspector/web-active-sessions.png?fit=max\&auto=format\&n=wLu3KAa2YGoA7yJe\&q=85\&s=8e635a422faaefb526729b731c15fe51)

Sessions from a closed tab, another open tab, a browser that never opened its stream, a crashed server, and this tab.

**Terminate** closes the session's connection, which ends its stdio server process, and drops it from the list. A tab still attached to it is told that the connection was terminated. The refresh button re-reads the list, and **New tab** opens another Inspector tab with its own session.

![](https://mintcdn.com/mcp/wLu3KAa2YGoA7yJe/images/inspector/web-active-sessions-terminated.png?fit=max\&auto=format\&n=wLu3KAa2YGoA7yJe\&q=85\&s=04363e9b2e14a3fa92e01e5ecc89390b)

The same list after terminating the session the other open tab was using.

### One held connection per tab

A browser allows only six HTTP/1.1 connections per host, shared by every tab of that origin, so each Inspector tab holds exactly **one** open event stream to the backend and routes every session it opens onto it. Enough tabs can still use up the browser's pool, and the browser then queues requests rather than failing them. A tab that detects this opens Active Sessions with a **Browser connection limit reached** warning: it cannot operate properly until another Inspector tab is closed. The warning clears once the queued request completes.

The list and the terminate action are backend routes, `GET /api/mcp/sessions` and `DELETE /api/mcp/sessions/<id>`, and like every other `/api` route they require the [session token](#the-session-token).
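
A script can call both routes with `curl`. A minimal sketch, using the default port, with the token sent in the `x-mcp-remote-auth: Bearer <token>` request header. Pin the token with `MCP_INSPECTOR_API_TOKEN` when you launch the Inspector, and set the same value for the script. `list_sessions` and `terminate_session` are hypothetical helper names.

```bash theme={null}
base=http://127.0.0.1:6274   # default bind address and port

# MCP_INSPECTOR_API_TOKEN holds the session token.
# The :? expansion aborts with a message if it is unset or empty.
list_sessions() {
  curl -fsS -H "x-mcp-remote-auth: Bearer ${MCP_INSPECTOR_API_TOKEN:?set the session token}" \
    "$base/api/mcp/sessions"
}

# terminate_session <session id>
terminate_session() {
  curl -fsS -X DELETE -H "x-mcp-remote-auth: Bearer ${MCP_INSPECTOR_API_TOKEN:?set the session token}" \
    "$base/api/mcp/sessions/$1"
}
```

`-f` makes `curl` exit non-zero on an HTTP error, so a rejected token fails the script instead of printing an error body as if it were the list.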

## Servers

The Servers screen is the entry point. A server row carries its transport, its connection state, and a control that opens its per-server settings.

Where that list comes from, and whether it's editable, depends on how you launched:

| Launch | Server list | Editable? |
| - | - | - |
| `mcp-inspector --web` | The default catalog `~/.mcp-inspector/mcp.json`, seeded on first launch | Yes |
| `--catalog <path>` | That file, seeded with the sample servers if missing | Yes |
| `--config <path>` | That file, read-only (never written or seeded) | No |
| `--server-url <url>` or a positional command | One ad-hoc server, held in memory | No |

On a first launch the web client seeds the catalog with three sample servers: a filesystem server scoped to `/tmp`, the canonical "everything" reference server, and the MCP org's hosted example server (Streamable HTTP, with OAuth via dynamic client registration). See [Configuration and flags](/docs/2026-07-28/tools/inspector/configuration) for the full rules, including why the CLI and TUI seed an empty catalog instead.
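
The practical choice is usually between `--catalog` and `--config`: one may write to the file, the other never does. A sketch of a wrapper that makes the choice explicit; `open_inspector` and its `shared` / `scratch` modes are hypothetical.

```bash theme={null}
# Hypothetical wrapper: open_inspector <shared|scratch> <path>
open_inspector() {
  case $1 in
    shared)
      # --config is never seeded, so fail early when the file is missing.
      [ -f "$2" ] || { echo "no such config: $2" >&2; return 1; }
      npx @modelcontextprotocol/inspector --config "$2"
      ;;
    scratch)
      # --catalog is editable and is seeded with the sample servers if missing.
      npx @modelcontextprotocol/inspector --catalog "$2"
      ;;
    *)
      echo "usage: open_inspector <shared|scratch> <path>" >&2
      return 2
      ;;
  esac
}
```

Use `shared` for a file checked into a repository, so that edits in the UI can't change it.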

### Server Settings

* **Protocol Era**: `legacy` / `auto` / `modern`. See [Protocol eras](/docs/2026-07-28/tools/inspector/protocol-eras).
* **Log Level per Request**: the level a modern-era connection stamps on each outgoing request by default, or `off` to opt out (see [Logging](/docs/2026-07-28/tools/inspector/protocol-eras#logging)).
* **Advertised Extensions**: which extensions the Inspector declares in `capabilities.extensions`. A debugging knob: a server may legitimately change what it registers based on what you advertise. Uncheck the Tasks extension and reconnect against the `test-servers/configs/advertised-extensions-http.json` fixture (setup in [Reproducing each era locally](/docs/2026-07-28/tools/inspector/protocol-eras#reproducing-each-era-locally)) to watch a tool disappear.
* **Roots**: the roots advertised via the `roots` client capability. `@modelcontextprotocol/server-filesystem`, for instance, calls `roots/list` to learn its allowed directories.
* **Headers**, **timeouts**, and **OAuth** fields. Headers are saved in the catalog as written; OAuth client secrets and stdio `env:` values go to the [secret store](/docs/2026-07-28/tools/inspector/configuration#where-secrets-are-stored).
* **OAuth Settings**:
  * Client ID and secret, and a read-only **Redirect URI** to copy into a pre-registered client (it follows the origin you opened the Inspector at and the [callback path](#client-settings)).
  * **Scopes** (space-separated), **Request refresh token**, and **Send scope on token refresh**.
  * **Skip issuer metadata validation**, only for a trusted authorization server known to publish a non-matching issuer, such as Microsoft Entra ID's multi-tenant endpoints.
  * **Use DPoP (sender-constrained tokens)** and **Revoke tokens on clear**.
  * Additional authorization parameters, and authorization and token URL overrides.
  * **Insufficient-scope response**, which decides whether a `403 insufficient_scope` triggers [step-up](/docs/2026-07-28/tools/inspector/authorization#mid-session-re-authorization) or surfaces the error.
  * **Enterprise-managed authorization** routes the connection through the enterprise IdP set up in [Client Settings](#client-settings) instead of an interactive login, and adds a **Resource AS Client Private Key** and a **Resource AS Expected Issuer** to pin.
  * **Clear stored OAuth state** removes the server's tokens and client registration.
* **Fetch Lists One Page at a Time**: when off, list results are auto-aggregated across pages on connect; when on, each list loads page 1 only with a **Load next page** control and an *N pages loaded* status. Reproduce with `test-servers/configs/pagination-http.json`, which paginates 12 tools, resources, and prompts into three pages each.
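
Auto-aggregation across pages is a cursor loop: request a page, keep its items, and repeat with the returned cursor until none comes back. A sketch with a fake server standing in for the real one; `fetch_page`, `fetch_all`, the `cursor:` line format, and the even split of 12 items into pages of four are assumptions for illustration.

```bash theme={null}
# Hypothetical stand-in for a paginated list call: 12 items, 4 per page.
# Prints the items, then a "cursor:<n>" line if more pages remain.
fetch_page() {
  local start=${1:-0} i
  for ((i = start + 1; i <= start + 4; i++)); do echo "tool-$i"; done
  if ((start + 4 < 12)); then echo "cursor:$((start + 4))"; fi
}

# Setting off: follow cursors until the last page.
fetch_all() {
  local cursor='' page
  while :; do
    page=$(fetch_page "$cursor")
    grep -v '^cursor:' <<<"$page"                    # keep the items
    cursor=$(sed -n 's/^cursor://p' <<<"$page")      # empty on the last page
    [ -n "$cursor" ] || break
  done
}

fetch_all | grep -c .   # 12
```

With the setting on, each **Load next page** click corresponds to one pass through that loop.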

A footer at the bottom of **Server Settings**, **Client Settings** and the **Add / Edit / Clone server** dialogs names the secret store in use, so you see it where you type a secret. It turns into a warning when secrets are memory-only (lost on restart), in an unencrypted file, in a file with loose permissions, or in a file that can't be read.

![](https://mintcdn.com/mcp/gk28X8wi_tbRYzej/images/inspector/web-server-settings.png?fit=max\&auto=format\&n=gk28X8wi_tbRYzej\&q=85\&s=d42be09ee8de7e45e58a8ff1a444ba52)

Server Settings with Advertised Extensions expanded. Unchecking one changes what the Inspector declares at connect.

### Clearing OAuth state

A server with stored OAuth credentials offers **Clear OAuth** in two places: an icon in the header, to the right of the disconnect button, and a button on its card in the server list, whether or not the server is connected. Both ask for confirmation, because clearing deletes the stored tokens and client registration, revokes the grant unless **Revoke tokens on clear** is off, and ends a live session. The next connect runs a fresh authorization flow.

### Client Settings

**Client settings** in the header holds install-level configuration, saved to `client.json` (the IdP client secret goes to the secret store) and shared by every server:

* **Enterprise-Managed Authorization**: the enterprise IdP's **Issuer**, **IdP Client ID**, and **IdP Client Secret**. Servers opt in from their own OAuth Settings. See [Authorization](/docs/2026-07-28/tools/inspector/authorization).
* **OAuth Client ID Metadata Document**: a URL the Inspector uses as its client ID with authorization servers that support CIMD.
* **OAuth Redirect**: the **Callback path** the authorization server redirects back to, for a client registration that lists a path other than the default `/oauth/callback`. The resulting redirect URI is shown beneath it.
* **Webhook receiver (Events)**: the public address of the Inspector's [webhook receiver](#events). This one is not saved: it lasts for the life of the process.

## Server Cards

A [Server Card](/seps/2127-mcp-server-cards) (SEP-2127, `io.modelcontextprotocol/server-card`) is a static JSON document, served as `application/mcp-server-card+json`, that describes a remote MCP server well enough to connect to it before any protocol exchange. It gives the server's name and version and one or more remotes. Each remote has a URL that may contain `{var}` templates, the headers and variables it needs, and the protocol versions it supports. A server publishes its card at `<mcp-url>/server-card`, and a domain can list several in an AI Catalog at `/.well-known/ai-catalog.json`.
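
A templated remote URL becomes connectable once every `{var}` has a value. A minimal sketch of that substitution; `fill_template` and the `weather.example` URL are hypothetical.

```bash theme={null}
# Hypothetical helper: fill_template <url> name=value...
fill_template() {
  local url=$1 pair token value
  shift
  for pair in "$@"; do
    token="{${pair%%=*}}"            # e.g. {region}
    value=${pair#*=}
    url=${url//"$token"/"$value"}
  done
  # Anything still in braces is an unfilled variable.
  case $url in
    *'{'*'}'*) echo "unfilled variable in: $url" >&2; return 1 ;;
  esac
  echo "$url"
}

fill_template 'https://{region}.weather.example/mcp' region=eu   # https://eu.weather.example/mcp
```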

Since Inspector 2.21.0 the web client imports a server from its card, shows a connected server's card beside the live connection, and checks how a card is hosted. A card is advisory: wherever it disagrees with the live connection, the live value wins.

### Importing from a card

**Add Servers → Import from Server Card…** takes one input, **Card URL, MCP server URL, or domain**:

* **A URL** is fetched as a card. If it isn't one, the reserved location `<url>/server-card` is tried once, and the validation results say which URL answered.
* **A bare domain** (`example.com`) is looked up at `https://example.com/.well-known/ai-catalog.json`. A URL ending in `/.well-known/ai-catalog.json` is read as a catalog too, so a local server's `http://localhost:3000/.well-known/ai-catalog.json` works.
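
These rules can be sketched as a function that prints the lookups for an input, in the order they are tried. `card_candidates` is a hypothetical name.

```bash theme={null}
# Hypothetical helper: print "<kind> <url>" for each lookup, in order.
card_candidates() {
  case $1 in
    http://*/.well-known/ai-catalog.json | https://*/.well-known/ai-catalog.json)
      echo "catalog $1"
      ;;
    http://* | https://*)
      echo "card $1"
      echo "card $1/server-card"   # fallback
      ;;
    *)
      echo "catalog https://$1/.well-known/ai-catalog.json"   # bare domain
      ;;
  esac
}

card_candidates example.com   # catalog https://example.com/.well-known/ai-catalog.json
```

A bare domain always resolves to `https`, which is why a local plain-HTTP catalog has to be entered as a full URL.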

**Fetch** is a split button: its arrow switches it to **Check**, which runs the [hosting checks](#hosting-checks) instead of importing. **Check** takes a card URL, a catalog URL, or a domain. It checks a URL exactly as given, without trying `<url>/server-card`, so enter the card's URL rather than the MCP server's. The button is enabled once the field holds a target the selected action accepts.

![](https://mintcdn.com/mcp/1alp9lkPYlAPszE-/images/inspector/web-server-card-fetch.png?fit=max\&auto=format\&n=1alp9lkPYlAPszE-\&q=85\&s=9c80c3683539ae36a8abbef0de8f59ea)

The first step, with an MCP server URL entered. Fetch looks the card up at that URL, then at its reserved /server-card location.

From a catalog you pick one server:

* **Origins:** each row says where the server is **Listed by** and where it is **Hosted by**, with an **Other domain** badge when the two differ.
* **Duplicates:** entries describing the same remote URL are shown once.
* **Broken entries:** an entry whose card can't be fetched or validated stays in the list, disabled, with the reason.
* **No connection yet:** nothing connects from the picker. **Continue** only opens the next step.

![](https://mintcdn.com/mcp/1alp9lkPYlAPszE-/images/inspector/web-server-card-catalog.png?fit=max\&auto=format\&n=1alp9lkPYlAPszE-\&q=85\&s=5c47aa1c06b2563a950416a8512ee9bc)

The AI Catalog picker: one row per remote, with where it is listed and where it is hosted. The second entry's card answers 404, so it can't be chosen.

Then configure the remote. The step is one set of collapsible sections, in order: **Validation**, **Remote** (when the card offers several), the remote's inputs, **What will be saved**, **Server name** and **Card JSON**. Each input the remote declares becomes a field under **URL Variables** or **Headers**:

| The card declares | The form shows |
| - | - |
| `isRequired` | `*` after the label. **Add Server** stays disabled until the field is filled. |
| `isSecret` | A masked field with a reveal toggle. The value is masked in the preview too. |
| `choices` | A select limited to them. |
| `default` | The field, pre-filled. |
| A fixed `value` | The header as read-only text, marked "(fixed by the card)". |
| A number or boolean `format` | A number input or a switch, whose value is converted to the string form the remote expects. |

**What will be saved** previews the URL and headers exactly as they will be saved and sent. **Validation** reports the schema check, the URL that answered, and warnings such as a card fetched over plain HTTP, with a count of each kind in its header. When **Add Server** is disabled, the reason is shown beside it. **Server name** defaults to an id derived from the card's name, or to the next free one (`weather-2`) when a server already has that id. **Card JSON** shows the raw card, with a copy button.

The server is saved as an ordinary Streamable HTTP or SSE entry with its URL and headers. The one card-specific thing kept is where the card came from, the `serverCard` field of the [catalog](/docs/2026-07-28/tools/inspector/configuration#catalog-file-format), so the card can be found again. The card itself is never stored.

If you already have the card JSON, paste it into **Import from registry config** (the first step links to it), which configures its remotes the same way. **Check**, on the first step's split button, runs the [hosting checks](#hosting-checks) on what you typed without connecting.

![](https://mintcdn.com/mcp/1alp9lkPYlAPszE-/images/inspector/web-server-card-import.png?fit=max\&auto=format\&n=1alp9lkPYlAPszE-\&q=85\&s=85bef6d6769f0e8450d6493976887d39)

Configuring a card's remote. The region choice and the secret API key are form fields, the fixed header is read-only, and the preview shows the URL and headers that will be saved, with the secret masked.

### The card of a connected server

For a Streamable HTTP or SSE connection, **Connection Info** (whose sections are all collapsible) has a **Server Card** section, with **Run hosting checks** and **Refresh** at its top. The card comes from the source saved at import or, failing that, from the reserved `<server URL>/server-card`. The **Source** line says which of the two was used, where the card came from (same origin, or every origin a redirect passed through), whether it was fetched over HTTPS, when it was fetched, and its `ETag`.

The section opens with a table of every **difference from the live connection**, in which the live value is authoritative. Below the table are the card's source, name, title, version, description, remotes and extensions info. The comparisons are:

* **Server info:** the card's `name`, `version`, `title`, `websiteUrl`, `description` and `icons` against the server's `serverInfo`. A modern server may omit `serverInfo`; those fields are then listed as "Not compared, not reported by the server" rather than graded.
* **Protocol versions:** the card's `supportedProtocolVersions` against `server/discover`'s `supportedVersions` on a modern connection, or against the negotiated version on a legacy one.
* **The remote:** the matching remote is the one whose URL, with its `{var}` templates filled, equals the connected URL, and it is compared on transport type. Having no matching remote counts as a difference of its own.

A server that doesn't publish a card (`400`, `404`, `405`, `406` or `410`) is shown neutrally, never as a warning: a card is optional. Any other status, or a card that fails validation, is shown as an error. **Card JSON** opens the raw card, and **Refresh** revalidates it. Cards are cached in memory for the card's `max-age`, revalidated with `If-None-Match`, and never polled.
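
To predict how a server's reserved location will be shown, map its status code the same way. A sketch, where a `200` goes on to validation and a `304` reuses the cached card; `card_outcome` and `reserved_card_outcome` are hypothetical names.

```bash theme={null}
# Hypothetical helper: classify the HTTP status of a card request.
card_outcome() {
  case $1 in
    200) echo 'validate the card' ;;
    304) echo 'reuse the cached card' ;;             # answer to If-None-Match
    400 | 404 | 405 | 406 | 410) echo 'no card (neutral)' ;;
    *) echo 'error' ;;
  esac
}

# Hypothetical helper: fetch <server URL>/server-card, following redirects.
reserved_card_outcome() {
  card_outcome "$(curl -sL -o /dev/null -w '%{http_code}' "$1/server-card")"
}

card_outcome 404   # no card (neutral)
card_outcome 500   # error
```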

![](https://mintcdn.com/mcp/1alp9lkPYlAPszE-/images/inspector/web-server-card-section.png?fit=max\&auto=format\&n=1alp9lkPYlAPszE-\&q=85\&s=2f84487d6759ba06080c6e8f3518a65e)

The Server Card section of Connection Info. The card's version and title disagree with the live server, and its Events entry is untrusted because the card came over plain HTTP.

#### Extensions info and trust

**Extensions info** lists each `extensionsInfo` entry on the card's remotes with a badge.

* **Trusted:** the card came over HTTPS from the remote URL's own origin, with no cross-origin redirect. Only a trusted entry is ever used, for example when the [Events webhook receiver](#events) takes signing keys from it.
* **Untrusted,** with the reason: "Card fetched over HTTP", "Card hosted on another origin", "Redirected from another origin", "Inline catalog entry", or "Remote URL has unfilled variables". An untrusted entry is shown for information and never used.

An entry never enables or hides a feature: whether a server supports an extension is still decided by the capabilities it negotiates.
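
The trust rule is a short series of URL comparisons. A simplified sketch: it prints only the badge and not the reason, it compares only the first and last URL of a redirect chain, it treats origins as plain strings (no default-port or case normalization), and it leaves out inline catalog entries. `origin` and `card_trust` are hypothetical names.

```bash theme={null}
# Hypothetical helper: scheme://host[:port], compared as a plain string.
origin() {
  printf '%s\n' "$1" | sed -E 's|^([a-z]+://[^/?#]+).*|\1|'
}

# Hypothetical helper: card_trust <requested URL> <URL that answered> <remote URL>
card_trust() {
  case $3 in
    *'{'*'}'*) echo 'Untrusted'; return ;;   # unfilled variables
  esac
  case $2 in
    https://*) ;;
    *) echo 'Untrusted'; return ;;           # not HTTPS
  esac
  if [ "$(origin "$2")" != "$(origin "$3")" ]; then
    echo 'Untrusted'                         # not the remote URL's own origin
  elif [ "$(origin "$1")" != "$(origin "$2")" ]; then
    echo 'Untrusted'                         # cross-origin redirect
  else
    echo 'Trusted'
  fi
}

card=https://a.example/mcp/server-card
card_trust "$card" "$card" https://a.example/mcp   # Trusted
card_trust "$card" "$card" https://b.example/mcp   # Untrusted
```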

### Hosting checks

**Run hosting checks** (in the Connection Info section) or **Check** (on the import dialog's split button) opens **Server Card Hosting Checks**: a per-check report on how a card, or a domain's AI Catalog and the first 20 cards it lists, is served. Cards beyond the first 20 are reported as skipped. The grading follows the ext-server-card discovery guidance and, where that leaves a choice, the `sep-2127-server-card` conformance scenario.

| Group | Checks |
| - | - |
| **Document** | Reachable (a 2xx on a plain `GET`; `400`, `404`, `405`, `406` and `410` mean no card is offered and skip the rest), Schema, Media type, HTTPS |
| **CORS preflight** | An `OPTIONS` request with an `Origin`: Status, `Allow-Origin`, `Allow-Methods`, `Allow-Headers` |
| **CORS on GET** | A `GET` with an `Origin`: `Allow-Origin`, and `Expose-Headers` including `ETag` |
| **CORS (this browser)** | A real `fetch` from the Inspector page: whether the card is readable, and whether the page can read its `ETag` |
| **Caching** | `Cache-Control` (`public, max-age=3600`), an `ETag`, and a `304` on revalidation with `If-None-Match` |
| **Consistency** | The [differences from the live connection](#the-card-of-a-connected-server). Skipped when nothing is connected. |

CORS is checked twice: the backend's probes can read every header and say exactly what is missing, but only a browser enforces CORS, so the browser probe is the ground truth. A failure is a missed requirement, such as a schema error or a missing CORS header. A warning is a missed recommendation, such as a wrong media type, plain HTTP or a different `Cache-Control`. The checks sit in a **Checks** section whose header totals them, and **Requests** lists every request the run made. The same checks, without the browser group, run from the CLI's [`server-card/check`](/docs/2026-07-28/tools/inspector/cli#server-cards).
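
While fixing a host, you can approximate the preflight, `GET`, and revalidation probes with `curl`. A sketch rather than the Inspector's exact requests: the `Origin` value is a placeholder, and the four function names are hypothetical. It prints headers for you to read and grades nothing.

```bash theme={null}
# Hypothetical helper: print response headers only. The Origin value is a placeholder.
card_headers() {
  curl -sS -o /dev/null -D - -H 'Origin: https://example.org' "$@" | tr -d '\r'
}

# CORS preflight: status line and Access-Control-Allow-* headers.
# Requests the content-type and if-none-match headers.
card_preflight() {
  card_headers -X OPTIONS -H 'Access-Control-Request-Method: GET' \
    -H 'Access-Control-Request-Headers: content-type, if-none-match' "$1" |
    grep -iE '^(HTTP/|access-control-allow-)'
}

# GET with an Origin: CORS, media type, and caching headers.
card_get() {
  card_headers "$1" |
    grep -iE '^(HTTP/|access-control-|content-type:|cache-control:|etag:)'
}

# Revalidation: send the ETag back and print the status code (304 is the goal).
card_revalidate() {
  local etag
  etag=$(card_headers "$1" | sed -n 's/^[Ee][Tt][Aa][Gg]: *//p')
  [ -n "$etag" ] || { echo 'no ETag' >&2; return 1; }
  curl -sS -o /dev/null -w '%{http_code}\n' -H "If-None-Match: $etag" "$1"
}
```

`curl` does not enforce CORS, so these probes cannot replace the **CORS (this browser)** group.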

![](https://mintcdn.com/mcp/1alp9lkPYlAPszE-/images/inspector/web-server-card-checks.png?fit=max\&auto=format\&n=1alp9lkPYlAPszE-\&q=85\&s=186cbf59b5278ab23db6f1190b7e9448)

Hosting checks for a connected server's card. Plain HTTP and the two differences from the live server are warnings; every CORS and caching check passes.

## Tools

Select a tool to see its description, its input schema rendered as a form, and its annotations. Fill in the form and call the tool; the result renders below, with structured content, embedded resources, and images handled natively.

On modern-era servers this screen also shows mirrored `Mcp-Param-*` headers, excluded tools, and distinct `-32602` error panels, all covered in [Protocol eras](/docs/2026-07-28/tools/inspector/protocol-eras#tools-mirrored-headers-and-excluded-tools).

![](https://mintcdn.com/mcp/wLu3KAa2YGoA7yJe/images/inspector/web-tools.png?fit=max\&auto=format\&n=wLu3KAa2YGoA7yJe\&q=85\&s=2a49f6d49cec4fba8d693bd87692ad9b)

A selected tool's input schema rendered as a form, with its required city and units arguments filled in, ready to execute or load test.

### Run history

Each call you make is kept in a **History** panel below the form and result, up to 20 runs per tool, with its outcome, time, and duration. The history belongs to the session: disconnecting or switching servers clears it. Expand a run to see the arguments sent and the full result envelope. **Re-run** loads that run's arguments back into the form and sends them again. Tick two runs and choose **Compare** to see a diff of their arguments and results.

When the screen is too narrow to show the form and the result side by side, the result moves under the form. The Events screen stacks its columns the same way.

### Load testing

A tool's **Load test** button, beside **Execute Tool**, opens a panel that calls the tool, or a pasted scenario, repeatedly and concurrently over this tab's connection, then shows a latency and error-rate summary. See [Load testing](/docs/2026-07-28/tools/inspector/load-testing#in-the-web-client).

## Resources

Lists resources and resource templates with their MIME types and descriptions, reads content on selection, and offers **Subscribe** on servers that support subscriptions. The subscription mechanics differ by era; see [Resource subscriptions](/docs/2026-07-28/tools/inspector/protocol-eras#resource-subscriptions).

![](https://mintcdn.com/mcp/gk28X8wi_tbRYzej/images/inspector/web-resources.png?fit=max\&auto=format\&n=gk28X8wi_tbRYzej\&q=85\&s=1a94ea452e1ef8aaf2c9f486ed810b28)

A resource read, with an active subscription listed below the resource list.

## Prompts

Lists prompt templates with their arguments, and renders the generated messages for the arguments you supply, which is the fastest way to confirm a prompt produces what you intended.

![](https://mintcdn.com/mcp/gk28X8wi_tbRYzej/images/inspector/web-prompts.png?fit=max\&auto=format\&n=gk28X8wi_tbRYzej\&q=85\&s=81b16312b1adff5601622a72444b0f92)

A prompt rendered with the arguments supplied.

## Events

The Events tab inspects a server's [Events extension](/extensions/events/overview) (`io.modelcontextprotocol/events`). It appears only on a modern-era connection to a server that declares the extension, because the client never sends `events/*` on a legacy connection.

* **Event types**: the `events/list` result, with each type's description and the delivery modes it supports. Types excluded for invalid `x-mcp-header` annotations are listed with the reason.
* **Subscribe form**: the type's input and payload schemas, the headers its requests carry, an argument form, a delivery-mode picker (poll, push, or webhook) limited to the type's modes, and the mode's options. When the form matches a running subscription, **Subscribe** becomes **Unsubscribe**.
* **Subscriptions**: one card per subscription with its mode and state, the current cursor, and tallies of events, gaps, errors, reconnects, duplicates, and invalid payloads. **Stop**, **Resume**, and **Remove** control it, and **Filter Log** narrows the log to it.
* **Occurrences**: newest first, each payload shown as inert JSON text with a payload-schema validation badge, interleaved with gap, error, reconnect, and termination markers.

For **webhook** delivery the Inspector generates the signing secret (**Copy** and **Regenerate**; it is masked everywhere it is shown, including the Protocol and Network tabs) and can receive deliveries itself at `POST /webhooks/events` on the UI port.

A server only delivers to a public `https` address, so run a tunnel to the UI port (`ngrok http 127.0.0.1:6274`, or `cloudflared tunnel --url http://127.0.0.1:6274`) and give its URL with `--webhook-public-address` or `MCP_WEBHOOK_PUBLIC_ADDRESS`, or in **Client Settings → Webhook receiver (Events)**. The subscribe form's **Use the Inspector's receiver** then fills in the callback. Until a public address is set, the form shows **Set a public address…** instead. Changing the address does not move existing subscriptions; unsubscribe and subscribe again.

A server can also sign each delivery with ed25519 (a `v1a,` signature) and publish the public keys in its [Server Card](#server-cards), under `extensionsInfo["io.modelcontextprotocol/events"].webhooks`. With **Use the Inspector's receiver**, the subscribe form shows the keys (by `kid`) and any egress IP ranges when the card is [trusted](#extensions-info-and-trust), or says why they aren't used. Each delivery to the receiver then carries a badge in the occurrence log: **v1a verified**, **v1a failed**, **v1a absent**, or **v1a not checked**. The badge is informational: the `v1,` HMAC over the Inspector's secret stays the authority, so a delivery is never refused on its `v1a,` result, and egress ranges are shown but not enforced.

> [!WARNING]
>
> A tunnel forwards the whole port. With the default settings and `--web`, a
> request arriving under the tunnel's hostname reaches only the webhook receiver
> and `/healthz`. Don't add the tunnel's hostname to
> `MCP_INSPECTOR_ALLOWED_HOSTS` or `ALLOWED_ORIGINS`, which would serve the page
> and its API token to anyone with the URL, and don't use `--dev` behind a
> tunnel.
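
With a tunnel already running in another terminal, a launch for webhook testing might look like the sketch below. `launch_with_webhooks` is a hypothetical name, and the printed callback appends the receiver's path to the public address unless the address already ends in it.

```bash theme={null}
# Hypothetical helper: launch_with_webhooks <public https URL printed by the tunnel>
launch_with_webhooks() {
  case $1 in
    https://*) ;;
    *) echo 'servers only deliver to a public https address' >&2; return 1 ;;
  esac
  # /webhooks/events is appended unless the address already ends in it.
  case $1 in
    */webhooks/events) echo "expected callback: $1" ;;
    *) echo "expected callback: $1/webhooks/events" ;;
  esac
  # Plain --web (no --dev); the host and origin allow-lists are not touched here.
  npx @modelcontextprotocol/inspector --web --webhook-public-address "$1"
}
```

Keep browsing the Inspector itself at its loopback URL; the tunnel's address is only for the server's deliveries.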

## Apps

[MCP Apps](/extensions/apps/overview) are tools that carry UI. The Apps tab renders one in a sandboxed iframe served from a **separate port**, exercises the `ui/*` bridge, and shows the view's `ui/message` submissions and its `notifications/message` logs in panels below the frame.

* The sandbox listens on its own port, `6275` by default (set it with `MCP_SANDBOX_PORT`). An app whose UI resource declares `_meta.ui.domain` has its document served from a third listener, the app origin, on `6278` by default (`MCP_APP_ORIGIN_PORT`). Expose or forward both along with the web port.
* The sandbox is gated by a `frame-ancestors` CSP, and a bracketed IPv6 literal is not a valid CSP host-source, so browse the Inspector at `localhost`, `127.0.0.1`, a hostname, or a LAN IPv4, **not** at a bare `http://[::1]:...`.
* By default the sandbox URL is plain `http` on the bind address, so an `https://` Inspector page blocks the frame as mixed content. That applies whether the page is `https` through a proxy or through `INSPECTOR_TLS_KEY_PATH` and `INSPECTOR_TLS_CERT_PATH`, which cover the UI listener only. Behind a TLS reverse proxy, set `MCP_SANDBOX_FULL_ADDRESS` (and `MCP_APP_ORIGIN_FULL_ADDRESS`) to the public `https://` address the browser reaches each listener at. Neither may share an origin with the Inspector UI; a value that does is ignored with a warning.
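
When the Inspector runs on a remote machine, forwarding only the web port leaves the app frame unreachable. A minimal sketch that forwards all three listeners over SSH, assuming the default web port, loopback binding on the remote side, and port variables set locally to match the remote launch; `forward_inspector` is a hypothetical name.

```bash theme={null}
# Hypothetical helper: forward_inspector <ssh destination>
forward_inspector() {
  local args=() port
  # Web UI, sandbox, and app origin. Assumption: these match the remote launch.
  for port in 6274 "${MCP_SANDBOX_PORT:-6275}" "${MCP_APP_ORIGIN_PORT:-6278}"; do
    args+=(-L "$port:127.0.0.1:$port")   # same port number on both ends
  done
  ssh -N "${args[@]}" "$1"               # -N: forward only, run no remote command
}
```

Keeping the port numbers identical on both ends means the loopback addresses the backend uses should also be valid in your local browser.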

The host enforces the app's grants. A view's `tools/call` for a tool whose `_meta.ui.visibility` excludes `"app"`, or that the server does not list, is refused with `-32602` before it reaches the server. A frame that tries to navigate away from the document the host loaded is removed, and the host shows why.

See [Recipes](/docs/2026-07-28/tools/inspector/recipes#reviewing-an-mcp-app) for the CLI-first automated review flow.

![](https://mintcdn.com/mcp/gk28X8wi_tbRYzej/images/inspector/web-apps.png?fit=max\&auto=format\&n=gk28X8wi_tbRYzej\&q=85\&s=bd311848514f7d251640012986abfc4d)

An MCP App rendered in its sandboxed frame, with the app's own logs below it.

## Protocol, Network, and Console

The three tabs show the same connection at different layers:

* **Protocol**: the JSON-RPC transcript. Requests paired with responses, notifications inline, [MRTR](/docs/2026-07-28/tools/inspector/protocol-eras#multi-round-tool-results-mrtr) rounds grouped as one conversation, and spec errors rendered by class.
* **Network**: the HTTP layer, for SSE and Streamable HTTP servers. Status codes, request and response headers, and bodies. On modern connections the standardized `Mcp-*` headers are highlighted and sentinel values decoded. Server Card and AI Catalog requests are listed under their own `discovery` category, beside `auth` and `transport`.
* **Console**: the connected stdio server process's `stderr`, which is where most stdio servers put their own diagnostics.

Credential values in Network headers and bodies are shown as `••••••••` behind a **Reveal** toggle, per body and per headers table; the log itself keeps them as sent. **Export** writes redacted copies. A URL's credential query parameters, webhook signing secrets, and truncated JSON bodies are removed when the entry is captured, so they cannot be revealed. Protocol and Console otherwise show traffic as sent. Entries can be cleared or exported.

![](https://mintcdn.com/mcp/gk28X8wi_tbRYzej/images/inspector/web-protocol.png?fit=max\&auto=format\&n=gk28X8wi_tbRYzej\&q=85\&s=f31338c83a389c5588f11c0d5b2b97ed)

The Protocol tab with an entry expanded, showing the full JSON-RPC exchange.

## Deep links

A driver (a script, a CI harness, or the CLI's [`--print-handoff`](/docs/2026-07-28/tools/inspector/authorization#handing-off-from-the-web-client-to-the-cli)) can reach a *connected* Inspector with a single navigation:

```
http://127.0.0.1:6274/?serverUrl=<url>&transport=http|sse&autoConnect=<token>
```

| Parameter | Meaning |
| - | - |
| `serverUrl` | The MCP server URL. Restricted to `http:` / `https:`; a crafted `javascript:` or `file:` value is rejected. |
| `transport` | `http` (default) or `sse`. |
| `autoConnect` | **Required CSRF gate.** Must equal the per-launch session token, which only whatever launched the Inspector knows. |

Three further parameters land you on a *rendered app*: `openApp=<toolName>` names the tool, `appArgs=<base64url(JSON)>` supplies its arguments (merged over the tool's schema defaults), and `autoOpen=<token>` fires the tool call automatically. Because `autoOpen` fires a call, it carries the same mandatory token gate as `autoConnect`.
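
A driver has to percent-encode `serverUrl` and base64url-encode `appArgs`. A minimal sketch, using the default port and the `http` transport; the three function names, the `get_weather` tool, and the `tok123` token are hypothetical.

```bash theme={null}
# Hypothetical helper: percent-encode every byte except unreserved characters.
urlencode() {
  local LC_ALL=C s=$1 out='' c h i
  for ((i = 0; i < ${#s}; i++)); do
    c=${s:i:1}
    case $c in
      [A-Za-z0-9._~-]) out+=$c ;;
      *) printf -v h '%02X' "'$c"; out+=%${h: -2} ;;   # last two hex digits = the byte
    esac
  done
  printf '%s' "$out"
}

# Hypothetical helper: URL-safe alphabet.
base64url() {
  printf '%s' "$1" | base64 | tr -d '\n' | tr '+/' '-_'
}

# Hypothetical helper: deep_link <server URL> <token> [<tool> <JSON arguments>]
deep_link() {
  local url
  url="http://127.0.0.1:6274/?serverUrl=$(urlencode "$1")&transport=http"
  url+="&autoConnect=$(urlencode "$2")"
  if [ $# -ge 4 ]; then
    url+="&openApp=$(urlencode "$3")&appArgs=$(base64url "$4")"
    url+="&autoOpen=$(urlencode "$2")"   # same token gate as autoConnect
  fi
  echo "$url"
}

deep_link http://localhost:3000/mcp tok123 get_weather '{"city":"Paris"}'
```

The link embeds the session token, so keep it out of shared CI logs.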

## Host binding and origins

By default the Inspector binds `127.0.0.1` and accepts requests only from the loopback origins for its port. Treat both defaults as security boundaries, since the backend spawns processes on your machine.

A `Host` header allow-list runs ahead of every route, including `GET /`. A request is answered with `403` unless its `Host` is `localhost` or a `*.localhost` name, an IPv4 or bracketed IPv6 literal, the bind host, the hostname of an `ALLOWED_ORIGINS` entry, or an entry of `MCP_INSPECTOR_ALLOWED_HOSTS`. The port is not compared. A same-origin `GET /` carries no `Origin` header, so the origin allow-list never sees it; the `Host` check is what stops a DNS-rebinding page from loading the Inspector's page and reading the token out of it.
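
The rule can be sketched as a predicate over the `Host` value. This is an approximation, not the backend's code: the IP checks only test the shape of a literal, and `host_allowed` and the example hostnames are hypothetical. The extra arguments stand for the bind host and the configured hostnames.

```bash theme={null}
# Hypothetical helper: host_allowed <Host header> [<configured hostname>...]
host_allowed() {
  local host entry
  local ipv4='^[0-9]{1,3}(\.[0-9]{1,3}){3}$'
  local ipv6='^\[[0-9a-fA-F:.]+\](:[0-9]+)?$'
  host=$1
  shift
  if [[ $host =~ $ipv6 ]]; then return 0; fi  # checked before the port is stripped
  host=${host%:*}                             # the port is not compared
  if [[ $host =~ $ipv4 ]]; then return 0; fi
  case $host in
    localhost | *.localhost) return 0 ;;
  esac
  for entry in "$@"; do
    if [ "$host" = "$entry" ]; then return 0; fi
  done
  return 1
}

host_allowed localhost:6274 && echo pass || echo 403      # pass
host_allowed rebind.example:6274 && echo pass || echo 403 # 403
```

A rebinding attack points the attacker's own hostname at your loopback address, so the browser still sends that hostname as `Host` and the request is refused.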

Binding all interfaces (`HOST=0.0.0.0`) is **refused** unless you set `DANGEROUSLY_BIND_ALL_INTERFACES=true`. Binding a *specific* non-loopback address is allowed with no opt-in, since that's a single deliberate exposure rather than every interface at once.

See the [Hosting on a network](/docs/2026-07-28/tools/inspector/recipes#hosting-on-a-network) recipe for the full matrix, and [Configuration](/docs/2026-07-28/tools/inspector/configuration#web-backend-environment-variables) for the variables.